Use server-side compaction to keep your AI agent working on long tasks

Lesson 10 · 10 min

Writing a research report can take your AI agent hundreds of tool calls. Each tool call and its result add to the agent's conversation, which has to fit in Claude's context window. So the agent needs a way to make its conversation shorter as it goes.

Server-side compaction replaces the older messages with a summary that Claude writes. The summary is much shorter than those messages, so the agent can keep working.

With server-side compaction, you check the size of the conversation after each response. When the conversation gets close to filling the context window, you ask Claude for a summary and put the summary in place of the old messages.
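
Here is a minimal sketch of that check-and-swap loop, with no real API calls. The send and summarize functions are hypothetical stand-ins for the two kinds of request. The limit of 100 tokens and the cost of 20 tokens per message are made-up numbers, kept small so the demo compacts quickly.

```python
LIMIT = 100  # assumption: a tiny token limit, for this demo only


def send(history):
    """Hypothetical stand-in for a normal request: returns a reply and a size."""
    reply = {"role": "assistant", "content": "One more finding."}
    return reply, 20 * (len(history) + 1)  # assumption: 20 tokens per message


def summarize(history):
    """Hypothetical stand-in for the summary request."""
    return {"role": "assistant", "content": f"Summary of {len(history)} messages."}


history = [{"role": "user", "content": "Write the report."}]
sizes = []  # number of messages in history after each turn

for _ in range(4):
    reply, tokens = send(history)
    history.append(reply)
    if tokens > LIMIT:
        history = [summarize(history)]  # the summary replaces the old messages
    history.append({"role": "user", "content": "Keep going with the task."})
    sizes.append(len(history))

print(sizes)  # [3, 5, 2, 4]
```

The history grows for two turns, drops to two messages when the summary replaces it, then starts growing again.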

Check whether the conversation is getting too big

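After each response, add up input_tokens and output_tokens from the response's usage field. The next request repeats the last request and adds Claude's reply, so that total is roughly how big the next request will be, before any new tool results. If you use prompt caching, also add cache_creation_input_tokens and cache_read_input_tokens, because input_tokens doesn't count cached tokens.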

When the total passes a limit you choose, ask for a summary. Set the limit well below the size of the context window, because Claude has to read the whole conversation to summarize it and still needs room to write the summary.
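
One way to write the check is sketched here. The 1,000,000-token window is the context window of claude-opus-5-5. The 75% limit and both function names are assumptions, so use your model's real window size and a limit that suits your agent. The sketch also counts the two prompt caching fields when they are present.

```python
from types import SimpleNamespace

CONTEXT_WINDOW = 1_000_000  # the context window of claude-opus-5-5
LIMIT = int(CONTEXT_WINDOW * 0.75)  # assumption: leave 25% of the window free


def estimated_next_request(usage):
    """Hypothetical helper: roughly how many tokens the next request will hold."""
    # Cache fields may be missing or None, so treat both cases as zero.
    cache_written = getattr(usage, "cache_creation_input_tokens", 0) or 0
    cache_read = getattr(usage, "cache_read_input_tokens", 0) or 0
    return usage.input_tokens + usage.output_tokens + cache_written + cache_read


def needs_summary(usage, limit=LIMIT):
    """Hypothetical helper: True once the estimate passes the limit."""
    return estimated_next_request(usage) > limit


# A made-up usage object standing in for response.usage.
usage = SimpleNamespace(input_tokens=748_000, output_tokens=3_500)
print(estimated_next_request(usage))  # 751500
print(needs_summary(usage))  # True
```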

Quick check

Your AI agent writes a long research report and uses server-side compaction. You plan to ask for a summary only once the API returns an error saying the conversation is too big. What goes wrong?

Get Claude to summarize the conversation

To ask for a summary, send one extra request with the compaction setting. Give it the whole conversation and the same system prompt and tools as your other requests, so Claude knows what the agent is working on. Also add the beta header compact-2026-09-04, which turns on this beta feature.

python
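import anthropic

client = anthropic.Anthropic()

# system, tools, and history are the values your agent already sends.
summary = client.beta.messages.create(
    model="claude-opus-5-5",
    max_tokens=16000,
    betas=["compact-2026-09-04"],  # turns on the beta feature
    system=system,  # the same system prompt
    tools=tools,  # the same tools
    messages=history,  # the whole conversation
    compaction={"type": "summarize"},  # asks for a summary, not a normal reply
)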

The API answers this request with one compaction block instead of a normal reply. The block contains the summary in plain text.

A summary doesn't always come back. So check stop_reason before you use the block:

| If stop_reason is | Do this |
| --- | --- |
| "compaction" | Use the block. |
| "max_tokens" | The summary was cut off. Send the summary request again with a larger max_tokens. |
| Anything else | Leave the conversation as it is, and ask again after the next response. |

If the same stop_reason comes back again, check the docs, which list what to do for each one.
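
The three cases can be sketched as one small function. Here request_summary is a hypothetical wrapper around the summary request that takes a max_tokens value. Doubling max_tokens and retrying only once are assumptions you can change.

```python
from types import SimpleNamespace


def get_summary(request_summary, max_tokens=16000, max_retries=1):
    """Hypothetical helper: return the summary content, or None if there is none."""
    for _ in range(max_retries + 1):  # assumption: one retry by default
        response = request_summary(max_tokens)
        if response.stop_reason == "compaction":
            return response.content  # use the block
        if response.stop_reason != "max_tokens":
            return None  # keep history as it is and ask again later
        max_tokens *= 2  # assumption: double the budget after a cutoff
    return None  # still cut off after the retries


def fake_request(max_tokens):
    """Hypothetical stand-in that is cut off until it gets 32,000 tokens."""
    if max_tokens < 32000:
        return SimpleNamespace(stop_reason="max_tokens", content=[])
    return SimpleNamespace(stop_reason="compaction", content=["summary block"])


print(get_summary(fake_request))  # ['summary block']
```

Returning None lets the caller keep the old history, so a failed summary request never throws away the conversation.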

Continue the conversation from the summary

Once the summary comes back, replace everything in history with two messages: an assistant message that contains the compaction block, then the next message for Claude.

python
history = [
    {"role": "assistant", "content": summary.content},  # the block, as it came
    {"role": "user", "content": "Keep going with the task."},
]

Before the swap, history holds the full list of user and assistant messages. After the swap, it holds an assistant message with the compaction block (the summary), followed by the next user message.

Send the compaction block back exactly as it came. The block includes a signature, so the API rejects a block you changed. Send the beta header on every later request too, because each of those requests carries the block.
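
A simple way to avoid forgetting the header is to build every request's arguments in one place. In this sketch, request_args is a hypothetical helper, and the block is a placeholder because the code never looks inside it. Reusing a max_tokens of 16000 for normal requests is an assumption.

```python
BETA = "compact-2026-09-04"


def request_args(history, system, tools):
    """Hypothetical helper: arguments shared by every request after the swap."""
    return {
        "model": "claude-opus-5-5",
        "max_tokens": 16000,  # assumption: pick what your agent needs
        "betas": [BETA],  # needed because history carries the block
        "system": system,
        "tools": tools,
        "messages": history,
    }


summary_content = [object()]  # placeholder for summary.content, passed on untouched
history = [
    {"role": "assistant", "content": summary_content},
    {"role": "user", "content": "Keep going with the task."},
]

args = request_args(history, system="You write research reports.", tools=[])
print(args["betas"])  # ['compact-2026-09-04']
```

You would then send the request with client.beta.messages.create(**args).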

Once the summary replaces the old messages, Claude knows only what the summary says about them. If the summary leaves out a detail, Claude can't get it back. The summary is plain text, so images and documents in the old messages don't carry over. If a later request needs a PDF from before the summary, send that PDF again.
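
As a minimal sketch, resending a PDF means putting it in a new user message as a base64 document block, next to the question about it. The message_with_pdf helper and the question are hypothetical, and the bytes are a placeholder for the file your agent kept.

```python
import base64


def message_with_pdf(pdf_bytes, question):
    """Hypothetical helper: a user message that carries a PDF and a question."""
    data = base64.standard_b64encode(pdf_bytes).decode("ascii")
    return {
        "role": "user",
        "content": [
            {
                "type": "document",
                "source": {
                    "type": "base64",
                    "media_type": "application/pdf",
                    "data": data,
                },
            },
            {"type": "text", "text": question},
        ],
    }


pdf_bytes = b"%PDF-1.7 placeholder"  # assumption: read your real file here
message = message_with_pdf(pdf_bytes, "What does the table on page 2 show?")
print([block["type"] for block in message["content"]])  # ['document', 'text']
```

This only works if the agent still has the file, so keep files outside history, for example on disk.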

Quick check

Your AI agent is writing a research report. Early in the task, one of its requests included a PDF of survey results. After compaction, the agent needs Claude to read a chart in that PDF. What should the agent's next request do?

Key takeaways

  • Server-side compaction swaps your AI agent's older messages for a short summary, so the agent can keep working on a long task.
  • Ask for the summary while there's still room in the context window, because Claude has to read the whole conversation to write it.
  • Claude knows only what the summary says, so resend anything from the old messages that the agent still needs, such as a PDF.