Use the memory tool to save details your AI agent needs later

Lesson 11 · 10 min

Compaction replaces your AI agent's older messages with a summary from Claude. The summary keeps the gist of the work, but it can leave out a detail the agent needs later, such as a rule you set at the start.

The memory tool lets Claude save notes in files. The files are outside the conversation, so Claude can still read the rule after a compaction.

Add the memory tool to your agent's requests

To turn on the memory tool, add this entry to the tools list in your agent's requests:

```python
{"type": "memory_20250818", "name": "memory"}
```

That entry is all your requests need to turn on the memory tool. Unlike a tool you define yourself, the memory tool needs no input schema and no beta header.
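
Here is a minimal sketch of where that entry might go in a request body. The build_request helper is hypothetical, and the model ID and max_tokens value are placeholders you would replace with your own.

```python
MEMORY_TOOL = {"type": "memory_20250818", "name": "memory"}


def build_request(messages, model="your-model-id"):
    """Hypothetical helper: return a request body with the memory tool on."""
    return {
        "model": model,  # placeholder: use a real model ID
        "max_tokens": 1024,  # assumed value
        "messages": messages,
        "tools": [MEMORY_TOOL],  # your own tools can go in this list too
    }


request = build_request([{"role": "user", "content": "Start the migration."}])
```

Building every request through one helper makes it harder to leave the tool out of a request by accident.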

But like a tool you define yourself, the memory tool doesn't save anything on its own. Claude sends one of the tool's six commands, such as create to save a note or view to read one. Your code does the actual saving or reading and sends the result back to Claude.
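
That exchange could look like the sketch below, which assumes the response content is a list of plain dictionaries. The answer_memory_calls function and its run_command argument are hypothetical names, and the ID in the example is made up.

```python
def answer_memory_calls(content, run_command):
    """Hypothetical helper: run each memory command and collect the results."""
    results = []
    for block in content:
        if block["type"] == "tool_use" and block["name"] == "memory":
            results.append({
                "type": "tool_result",
                "tool_use_id": block["id"],  # ties the result to Claude's call
                "content": run_command(block["input"]),
            })
    # Tool results go back to Claude in a user message.
    return {"role": "user", "content": results}


content = [
    {"type": "text", "text": "I'll check my notes first."},
    {
        "type": "tool_use",
        "id": "toolu_example",  # made-up ID
        "name": "memory",
        "input": {"command": "view", "path": "/memories"},
    },
]

# A stand-in for your real storage code: it always returns the same listing.
reply = answer_memory_calls(content, lambda command: "rules.md")
```

If your agent has other tools, their results belong in the same user message.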

Claude names each note with a path like /memories/rules.md. That path is only a label, not a real location on your system. You decide where your code actually puts each note, such as in a folder on your disk or in a database.
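
As one illustration of the database option, this sketch uses each path as a key in a SQLite table. The notes table and the save_note and read_note functions are hypothetical.

```python
import sqlite3

# ":memory:" lasts only for this run. Use a file name to keep notes longer.
db = sqlite3.connect(":memory:")
# Hypothetical table: one row per note, keyed by the path Claude sent.
db.execute("CREATE TABLE notes (path TEXT PRIMARY KEY, body TEXT NOT NULL)")


def save_note(path, body):
    """Store the note, replacing any earlier note with the same path."""
    with db:  # commits when the block succeeds
        db.execute(
            "INSERT OR REPLACE INTO notes (path, body) VALUES (?, ?)",
            (path, body),
        )


def read_note(path):
    """Return the note's text, or None if no note has that path."""
    row = db.execute("SELECT body FROM notes WHERE path = ?", (path,)).fetchone()
    return row[0] if row else None


save_note("/memories/rules.md", "Leave the payments folder alone.")
```

No file named /memories/rules.md exists here. The path is only the key for a row.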

Write the code that saves and reads Claude's notes

Suppose your AI agent spends hours moving a large codebase to a new version of a library. At the start, you tell the agent to leave the payments folder alone because another team owns that code. When Claude saves that rule, its response ends with a tool_use block like this one:

```json
{
  "type": "tool_use",
  "id": "toolu_01C4D5E6F7G8H9I0J1K2L3M4",
  "name": "memory",
  "input": {
    "command": "create",
    "path": "/memories/rules.md",
    "file_text": "Leave the payments folder alone. Another team owns it.\n"
  }
}
```

Your code does three things with that command:

  1. Check the path. Make sure the path points inside the memory folder. The next section shows how.
  2. Write the file. Save the file_text in the real file that the path maps to.
  3. Send the result. Send Claude a tool_result block with a short message, such as "File created successfully at: /memories/rules.md".
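
The three steps might look like this minimal sketch, assuming the notes live in a folder on disk. MEMORY_DIR and handle_create are hypothetical names, and the path check is a short version rather than a complete set of safeguards.

```python
import tempfile
from pathlib import Path

# Hypothetical real folder behind /memories. A temporary folder stands in here.
MEMORY_DIR = Path(tempfile.mkdtemp()).resolve()
PREFIX = "/memories/"


def handle_create(block):
    """Carry out a create command and return the tool_result block."""
    command = block["input"]
    label = command["path"]

    # 1. Check the path: it must resolve to a location inside MEMORY_DIR.
    if not label.startswith(PREFIX):
        raise ValueError(f"Path not allowed: {label}")
    real = (MEMORY_DIR / label[len(PREFIX):]).resolve()
    if MEMORY_DIR not in real.parents:
        raise ValueError(f"Path not allowed: {label}")

    # 2. Write the file, creating any subfolders it needs.
    real.parent.mkdir(parents=True, exist_ok=True)
    real.write_text(command["file_text"], encoding="utf-8")

    # 3. Build the result that your code sends back to Claude.
    return {
        "type": "tool_result",
        "tool_use_id": block["id"],
        "content": f"File created successfully at: {label}",
    }
```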

Claude can also send five other commands, and your code needs to carry out each one:

Command       What your code does
view          Returns the list of files in a folder, or the text of one file
str_replace   Replaces some text in a file
insert        Inserts text at a given line of a file
delete        Deletes a file or folder
rename        Renames or moves a file or folder

The docs give the exact input and reply for each command.
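
One way to carry out those five commands on a disk folder is sketched below. The input names are old_str, new_str, insert_line, insert_text, old_path and new_path. The reply messages are kept short here, and the docs give the exact reply for each command. MEMORY_DIR, real_path and run_command are hypothetical names.

```python
import shutil
import tempfile
from pathlib import Path

# Hypothetical real folder behind /memories. A temporary folder stands in here.
MEMORY_DIR = Path(tempfile.mkdtemp()).resolve()


def real_path(label):
    """Map a /memories path to a real path, refusing anything outside the folder."""
    if label != "/memories" and not label.startswith("/memories/"):
        raise ValueError(f"Path not allowed: {label}")
    if ".." in label or "\\" in label:
        raise ValueError(f"Path not allowed: {label}")
    real = (MEMORY_DIR / label[len("/memories/"):]).resolve()
    if real != MEMORY_DIR and MEMORY_DIR not in real.parents:
        raise ValueError(f"Path not allowed: {label}")
    return real


def run_command(command):
    """Carry out one command."""
    name = command["command"]

    if name == "rename":
        old, new = real_path(command["old_path"]), real_path(command["new_path"])
        if old == MEMORY_DIR or new.exists():
            raise ValueError(f"Cannot rename: {command['old_path']}")
        new.parent.mkdir(parents=True, exist_ok=True)
        old.rename(new)
        return f"Renamed {command['old_path']} → {command['new_path']}"

    label = command["path"]
    real = real_path(label)

    if name == "view":
        if real.is_dir():
            return "\n".join(sorted(item.name for item in real.iterdir()))
        return real.read_text(encoding="utf-8")

    if name == "str_replace":
        text = real.read_text(encoding="utf-8")
        # Refuse unless there is exactly one match, so the edit is unambiguous.
        if text.count(command["old_str"]) != 1:
            raise ValueError(f"Expected exactly one match in {label}")
        text = text.replace(command["old_str"], command["new_str"])
        real.write_text(text, encoding="utf-8")
        return f"Replaced in {label}"

    if name == "insert":
        lines = real.read_text(encoding="utf-8").splitlines()
        at = command["insert_line"]  # insert after this line, 0 = top
        lines[at:at] = command["insert_text"].splitlines()
        real.write_text("\n".join(lines) + "\n", encoding="utf-8")
        return f"Inserted at line {at} in {label}"

    if name == "delete":
        if real == MEMORY_DIR:
            raise ValueError(f"Cannot delete: {label}")
        if real.is_dir():
            shutil.rmtree(real)
        else:
            real.unlink()
        return f"Deleted {label}"

    raise ValueError(f"Unknown command: {name}")
```

Every command gets its real location from real_path, so no command can skip the path check.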

Protect your other files from Claude's memory commands

Your code uses whatever path Claude sends. Look at this path: /memories/../../secrets.env. It starts with /memories, but each .. means "go up one folder." So the path leads out of the memory folder to a file of secrets.
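
This small sketch shows where such a path ends up when nothing checks it. The folder /srv/agent/memory and the unchecked_location function are hypothetical, and the code only works on strings, so it opens no files.

```python
import posixpath

MEMORY_DIR = "/srv/agent/memory"  # hypothetical real folder behind /memories


def unchecked_location(label):
    """Swap /memories for the real folder, then collapse each '..' step."""
    return posixpath.normpath(MEMORY_DIR + label[len("/memories"):])


print(unchecked_location("/memories/rules.md"))  # /srv/agent/memory/rules.md
print(unchecked_location("/memories/../../secrets.env"))  # /srv/secrets.env
```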

Code that follows that path lets Claude read, change or delete files that were never notes. Leaving a folder this way is called path traversal. So check every path in every command before your code reads, writes or deletes a file. A rename command has two paths, so check both.

Your code should refuse a command if any of these is true:

  • The path doesn't start with /memories.
  • The path contains .. or a backslash, either of which can lead out of the folder.
  • The file's real location is outside the memory folder. A symbolic link inside the folder can point anywhere, so check where the path really ends up.
  • The command would delete or rename the memory folder itself, along with every note in it.

The docs list more safeguards.
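
The four checks above could be written as the sketch below, which is a starting point and not a full list of safeguards. RefusedCommand, check_path and check_command are hypothetical names, and the old_path and new_path inputs for rename are assumptions to confirm in the docs.

```python
from pathlib import Path


class RefusedCommand(Exception):
    """Hypothetical error for a command your code won't carry out."""


def check_path(label, memory_dir):
    """Return the real location of a path, or raise RefusedCommand."""
    root = Path(memory_dir).resolve()
    # The slash keeps out lookalike paths such as /memories-old.
    if label != "/memories" and not label.startswith("/memories/"):
        raise RefusedCommand(label)
    if ".." in label or "\\" in label:
        raise RefusedCommand(label)
    # resolve() follows symbolic links, so this is where the path really ends up.
    real = (root / label[len("/memories"):].lstrip("/")).resolve()
    if real != root and root not in real.parents:
        raise RefusedCommand(label)
    return real


def check_command(command, memory_dir):
    """Check every path in a command and return their real locations."""
    # Assumed input names: rename has two paths, the other commands have one.
    is_rename = command["command"] == "rename"
    keys = ("old_path", "new_path") if is_rename else ("path",)
    reals = [check_path(command[key], memory_dir) for key in keys]
    # Never delete or rename the memory folder itself.
    if command["command"] in ("delete", "rename"):
        if Path(memory_dir).resolve() in reals:
            raise RefusedCommand("/memories")
    return reals
```

Call check_command before your code touches any file, and use only the real locations it returns.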

When your code refuses a command, send the error back to Claude in a tool_result with is_error set to true. Name only the path Claude sent, so the real location of your files never appears in the conversation.
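
A minimal sketch of such an error result follows. The error_result and view_file helpers, the message wording and the ID are all hypothetical. The second helper applies the same rule to file errors, because Python's full error text can include the real file name.

```python
def error_result(tool_use_id, label, reason):
    """Hypothetical helper: build an error that names only Claude's path."""
    return {
        "type": "tool_result",
        "tool_use_id": tool_use_id,
        "content": f"Error: {reason}: {label}",  # assumed wording
        "is_error": True,
    }


def view_file(block, real):
    """Read a file. real is a pathlib.Path that already passed your checks."""
    try:
        text = real.read_text(encoding="utf-8")
    except OSError as error:
        # strerror holds the reason only, while str(error) adds the real path.
        return error_result(block["id"], block["input"]["path"], error.strerror)
    return {"type": "tool_result", "tool_use_id": block["id"], "content": text}


refusal = error_result(
    "toolu_example", "/memories/../../secrets.env", "Path not allowed"
)
```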

Quick check

Your AI agent sorts a large photo library and uses the memory tool. Claude sends a create command with the path /memories/../config/settings.json. What should your code do?

Tell Claude which details to save

Memory can bring back only the details that were saved there. If compaction's summary leaves out a detail that was never saved, that detail is lost. So tell Claude which details to save, for example in your system prompt: "Save each rule and decision for this task in memory."
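
In the codebase example, that instruction might sit in the request like this. The first sentence of the prompt, the model ID and the max_tokens value are assumptions for illustration.

```python
SYSTEM_PROMPT = (
    "You are moving a codebase to a new version of a library. "  # assumed task
    "Save each rule and decision for this task in memory."
)

request = {
    "model": "your-model-id",  # placeholder: use a real model ID
    "max_tokens": 1024,  # assumed value
    "system": SYSTEM_PROMPT,
    "tools": [{"type": "memory_20250818", "name": "memory"}],
    "messages": [
        {"role": "user", "content": "Leave the payments folder alone."},
    ],
}
```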

Saved details come back because the API adds text to Claude's system prompt whenever the memory tool is in your tools list. The added text starts with this line:

```text
IMPORTANT: ALWAYS VIEW YOUR MEMORY DIRECTORY BEFORE DOING ANYTHING ELSE.
```

The added text also tells Claude to record progress in memory during the task, because Claude's context window might be reset at any moment.

Compaction replaces only the older messages, not the system prompt. So after a compaction, the added text still tells Claude to view the memory folder first. In the codebase example, Claude can then view its note about the payments folder, and your code returns the rule.
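
This toy sketch shows why the rule survives. The compact function is a hypothetical stand-in with a fixed summary, not the way real compaction works, and a dictionary stands in for the memory folder.

```python
memory = {}  # stand-in for the memory folder, kept outside the conversation

messages = [
    {"role": "user", "content": "Leave the payments folder alone."},
    {"role": "assistant", "content": "Understood. I updated the first module."},
    {"role": "user", "content": "Continue with the next module."},
]

# Claude sent a create command early on, and your code stored the note.
memory["/memories/rules.md"] = "Leave the payments folder alone."


def compact(messages):
    """Hypothetical stand-in: replace all but the last message with a summary."""
    summary = {"role": "user", "content": "Summary: the migration is under way."}
    return [summary, messages[-1]]


messages = compact(messages)

rule_in_messages = any("payments" in message["content"] for message in messages)
print(rule_in_messages)  # False
print(memory["/memories/rules.md"])  # Leave the payments folder alone.
```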

Quick check

Your AI agent plans a conference over many hours and uses compaction and the memory tool. At the start, you tell the agent that the venue needs wheelchair access. After a compaction, the agent suggests a venue that has no wheelchair access. The memory folder has notes about the budget but nothing about access. What should you change?

Key takeaways

  • Details saved in memory survive a compaction, because memory is outside the conversation.
  • The memory tool does no work by itself, so your code saves and reads every note.
  • Check every path in every memory command, because a path can lead out of the memory folder to your other files.
  • You don't need to resend notes after a compaction, because the API tells Claude to view the memory folder first.
  • Memory can bring back only what was saved, so tell Claude which details to save.