Cache a conversation that has many turns

Lesson 7 · 15 min

When your app sends a conversation to the Messages API, each new request sends the entire conversation again: every message from the user and every reply from Claude so far. Each message from the user, with Claude's reply to it, is one turn of the conversation. After ten turns, most of each request is text Claude already read on an earlier turn. With prompt caching, Claude doesn't have to read that text again from the start, so each turn is faster and cheaper.

To cache a conversation, you add one setting to the request, and each reply from Claude shows whether caching worked.

Each request resends the whole conversation

In this example, a user named Alex is asking Claude about a research paper. When Alex sends a third message, your app sends this list of messages to the Messages API. Claude's replies are shortened here to fit on the page:

```python
paper = "..."  # placeholder for the full text of the paper

messages = [
    {"role": "user", "content": "I'm Alex. Here's a paper:\n\n" + paper},
    {"role": "assistant", "content": "Nice to meet you, Alex!"},
    {"role": "user", "content": "What's the main result?"},
    {"role": "assistant", "content": "A small model matched a large one."},
    {"role": "user", "content": "How did they measure that?"},  # the only new message
]
```

The first four messages come from the previous turn: the three your app sent, and Claude's reply to them. Only the last message, Alex's question, is new. So the text worth caching is the whole conversation so far, and the conversation gets longer every turn.

To cache text, you add a cache_control marker where that text ends, and the API caches everything from the start of the request up to the marker. If you put the marker on one message by hand and leave it there, the next turn adds messages after it, and those newest messages aren't cached.
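
Here is a minimal sketch of how a hand-placed marker falls behind. It makes no API call. The cached_prefix helper is hypothetical, a simplified stand-in for what the API does, and the last two messages are made up. The marker is a cache_control field on a content block.

```python
def cached_prefix(messages):
    """Hypothetical helper: return messages up to the last one with a marker."""
    end = 0
    for i, message in enumerate(messages):
        content = message["content"]
        # A marker sits on a content block, so a plain string can't hold one.
        if isinstance(content, list) and any("cache_control" in b for b in content):
            end = i + 1
    return messages[:end]


messages = [
    {"role": "user", "content": "What's the main result?"},
    {"role": "assistant", "content": "A small model matched a large one."},
    {
        "role": "user",
        "content": [
            {
                "type": "text",
                "text": "How did they measure that?",
                "cache_control": {"type": "ephemeral"},  # placed by hand
            }
        ],
    },
]
print(len(cached_prefix(messages)), "of", len(messages))  # 3 of 3

# The next turn adds two made-up messages, but the marker stays where it was.
messages.append({"role": "assistant", "content": "They ran the same tests."})
messages.append({"role": "user", "content": "Which tests?"})
print(len(cached_prefix(messages)), "of", len(messages))  # 3 of 5
```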

Turn on automatic caching

To keep the newest messages in Alex's conversation cached, use automatic caching. Instead of putting cache_control on one message, you pass it to messages.create() next to model and messages, so it applies to the whole request. The API then puts the marker at the end of each request for you, and the marker moves forward as the conversation grows. The API doesn't remember settings from earlier requests, so include the field in every request, not just the first:

```python
import anthropic

client = anthropic.Anthropic()

response = client.messages.create(
    model="claude-opus-5-5",
    max_tokens=4096,
    cache_control={"type": "ephemeral"},  # turns on automatic caching
    system="You are a helpful assistant that remembers our conversation.",
    messages=messages,
)
print(response.usage)
```

Each time your app sends a new request, the API puts the marker at the end of the request. In Alex's conversation, that's the end of Alex's newest message, so the API caches everything up to and including that message. Each request reads the earlier turns from the cache and writes only the new ones.

Figure: Three turns of Alex's conversation. On each turn a marker sits on Alex's newest message. On turns two and three, the messages from the earlier request are read from the cache, and the newer messages are written to it.
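
One way to make sure no request forgets the field is to send every turn through a single function. This is a minimal sketch, assuming client is an anthropic.Anthropic() client. The name send_turn is hypothetical, and error handling is left out.

```python
SYSTEM = "You are a helpful assistant that remembers our conversation."


def send_turn(client, messages, user_text):
    """Hypothetical helper: send one turn and add both messages to the history."""
    messages.append({"role": "user", "content": user_text})
    response = client.messages.create(
        model="claude-opus-5-5",
        max_tokens=4096,
        cache_control={"type": "ephemeral"},  # sent on every turn
        system=SYSTEM,
        messages=messages,
    )
    # Store the reply unchanged so the next request starts with the same text.
    messages.append({"role": "assistant", "content": response.content})
    return response
```

Start with an empty list and call send_turn(client, messages, text) for each message Alex sends. The function only ever appends, so earlier messages stay exactly as they were.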

If your system prompt never changes, you can also give it a marker of its own, and automatic caching handles the conversation after it.
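
To hold a marker, the system prompt has to be a list of content blocks instead of a plain string. This sketch shows one way the two markers could sit together. The build_request helper is hypothetical, and it assumes the system prompt is long enough to be cached.

```python
def build_request(system_prompt, messages):
    """Hypothetical helper: return the arguments for messages.create()."""
    return {
        "model": "claude-opus-5-5",
        "max_tokens": 4096,
        "cache_control": {"type": "ephemeral"},  # automatic marker, moves each turn
        "system": [
            {
                "type": "text",
                "text": system_prompt,
                "cache_control": {"type": "ephemeral"},  # fixed marker
            }
        ],
        "messages": messages,
    }


request = build_request(
    "You are a helpful assistant that remembers our conversation.",
    [{"role": "user", "content": "What's the main result?"}],
)
```

Send it with client.messages.create(**request).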

One platform works differently. Amazon Bedrock (bedrock-runtime) returns a 400 error for the top-level cache_control field on models that don't support automatic caching there. In that case, put the marker on the newest message yourself on every turn. How you do that depends on which Bedrock API you call:

  • InvokeModel: add cache_control to the end of the newest message.
  • Converse: add a cachePoint after the end of the newest message.
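
Both cases can be sketched as small functions that mark the newest message just before you send it. The function names are hypothetical. The sketch assumes content blocks are plain dictionaries, that Converse messages hold a list of blocks such as {"text": ...}, and that the cachePoint type is "default".

```python
import copy


def mark_for_invoke_model(messages):
    """Hypothetical helper: put cache_control on the newest message's last block."""
    marked = copy.deepcopy(messages)  # leave the stored history unmarked
    newest = marked[-1]
    if isinstance(newest["content"], str):
        # A plain string can't hold a marker, so turn it into a text block.
        newest["content"] = [{"type": "text", "text": newest["content"]}]
    newest["content"][-1]["cache_control"] = {"type": "ephemeral"}
    return marked


def mark_for_converse(messages):
    """Hypothetical helper: add a cachePoint block after the newest content."""
    marked = copy.deepcopy(messages)
    # Assumption: "default" is the cachePoint type to use.
    marked[-1]["content"].append({"cachePoint": {"type": "default"}})
    return marked


invoke_messages = mark_for_invoke_model(
    [{"role": "user", "content": "How did they measure that?"}]
)
converse_messages = mark_for_converse(
    [{"role": "user", "content": [{"text": "How did they measure that?"}]}]
)
```

Marking a copy keeps old markers from piling up in the history as the turns go by.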

Quick check

Your app's conversation grows with every turn. How do you keep the newest messages cached?

Check that caching is working

For each request, the API sends back a response with Claude's reply and a usage field. The usage field gives three input token counts, which together add up to all the tokens your app sent in the request:

  • Read from the cache: cache_read_input_tokens
  • Written to the cache: cache_creation_input_tokens
  • Not cached: input_tokens

If cache_read_input_tokens is greater than 0, the turn read from the cache. Here are example token counts for three turns of Alex's conversation:

| Turn | Read   | Written | Not cached |
|------|--------|---------|------------|
| 1    | 0      | 14,050  | 4          |
| 2    | 14,050 | 680     | 4          |
| 3    | 14,730 | 300     | 4          |

When caching works, the read count grows every turn, while the written count stays small after the first turn.
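
In these example numbers, each turn reads what the previous turn read plus what it wrote: 14,050 + 680 = 14,730. This sketch checks that pattern. The helper names are hypothetical, and SimpleNamespace stands in for response.usage.

```python
from types import SimpleNamespace


def usage(read, written, uncached):
    """Hypothetical stand-in for response.usage."""
    return SimpleNamespace(
        cache_read_input_tokens=read,
        cache_creation_input_tokens=written,
        input_tokens=uncached,
    )


def total_input(u):
    """Add the three counts to get every token sent in the request."""
    return u.cache_read_input_tokens + u.cache_creation_input_tokens + u.input_tokens


def reused_whole_cache(previous, current):
    """True if this turn read everything the previous turn left in the cache."""
    expected = previous.cache_read_input_tokens + previous.cache_creation_input_tokens
    return current.cache_read_input_tokens >= expected


turns = [usage(0, 14_050, 4), usage(14_050, 680, 4), usage(14_730, 300, 4)]

print([total_input(u) for u in turns])  # [14054, 14734, 15034]
print([reused_whole_cache(a, b) for a, b in zip(turns, turns[1:])])  # [True, True]
```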

Short requests aren't cached. On Claude Opus 5.5, a request needs at least 512 tokens, counting the system prompt. Until the conversation reaches that length, both cache counts show 0.
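
To tell a short request apart from a caching mistake, you could label each response as it arrives. In this sketch, cache_status, its labels, and the sample counts are hypothetical, and SimpleNamespace stands in for response.usage.

```python
from types import SimpleNamespace

MIN_TOKENS = 512  # minimum cacheable length on Claude Opus 5.5


def cache_status(usage):
    """Hypothetical helper: describe what caching did on this turn."""
    # "or 0" treats a missing count as zero.
    if (usage.cache_read_input_tokens or 0) > 0:
        return "read from the cache"
    if (usage.cache_creation_input_tokens or 0) > 0:
        return "written to the cache"
    # Both cache counts are 0, so input_tokens is the whole request.
    if usage.input_tokens < MIN_TOKENS:
        return "too short to cache"
    return "not cached: check that cache_control was sent"


short_request = SimpleNamespace(
    cache_read_input_tokens=0, cache_creation_input_tokens=0, input_tokens=120
)
print(cache_status(short_request))  # too short to cache
```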

Fix caching when it stops working

If cache_read_input_tokens is lower than on the previous turn, one of three things usually happened:

  1. An earlier message changed. The API reads from the cache only when the earlier messages match exactly. Resend earlier messages exactly as you first sent them.
  2. More than five minutes passed between requests. The cache expires five minutes after the start of the most recent request that used it. If Claude takes four minutes to reply, the user has only one minute left to send the next message. If your users often need more time, add "ttl": "1h" to cache_control for a one-hour cache. Writing to the one-hour cache costs twice as much as normal input, so you save money only if at least two later requests read the cached text.
  3. One request added 20 or more content blocks. The API looks for the cached text only among the last 20 content blocks in the request, and each document is one block. Claude's previous reply and the user's new question also count toward the 20 blocks. If Alex attaches 25 documents to one message, the cached text from the previous turn is too far back, so the API caches everything again. To fix this, add a second cache_control to Claude's previous reply, so the API also looks back from there. If Claude's previous reply has 20 or more blocks by itself, such as a reply with many citations, put it on the user's previous message instead. If you use the one-hour cache, add "ttl": "1h" to that cache_control too, because a five-minute marker can't come before a one-hour one.
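
You can test for all three causes in your own app. This is a rough sketch: the helper names are hypothetical, and it assumes you kept a deep copy of the messages from the previous request and recorded when that request started.

```python
def count_blocks(messages):
    """Count content blocks, treating a plain string as one block."""
    return sum(
        1 if isinstance(m["content"], str) else len(m["content"]) for m in messages
    )


def likely_causes(previous, current, seconds_since_start, ttl_seconds=300):
    """Hypothetical helper: list which of the three causes apply to this turn."""
    causes = []
    if current[: len(previous)] != previous:
        causes.append("earlier message changed")
    if seconds_since_start > ttl_seconds:
        causes.append("cache expired")
    # New blocks include Claude's previous reply and the user's new message.
    if count_blocks(current[len(previous):]) >= 20:
        causes.append("too many new blocks")
    return causes


previous = [{"role": "user", "content": "What's the main result?"}]
documents = [  # 25 made-up documents, one block each
    {
        "type": "document",
        "source": {"type": "text", "media_type": "text/plain", "data": f"Doc {n}"},
    }
    for n in range(25)
]
current = previous + [
    {"role": "assistant", "content": "A small model matched a large one."},
    {"role": "user", "content": documents},
]
print(likely_causes(previous, current, 60))  # ['too many new blocks']
```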
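
The break-even point for the one-hour cache comes from a little arithmetic. This sketch measures cost in multiples of the normal input price. On Claude Opus 5.5, a cache read costs 0.05 times normal input, so check current pricing if you use another model. The function names are hypothetical.

```python
WRITE_1H = 2.0  # a one-hour cache write costs twice the normal input price
READ = 0.05  # on Claude Opus 5.5, a cache read costs 0.05 times the normal input price


def cost_without_cache(later_requests):
    """The first request and every later one pay the normal price."""
    return 1.0 + later_requests


def cost_with_1h_cache(later_requests):
    """The first request writes the cache, and later requests read it."""
    return WRITE_1H + READ * later_requests


for n in range(4):
    print(n, f"{cost_without_cache(n):.2f}", f"{cost_with_1h_cache(n):.2f}")
# 0 1.00 2.00
# 1 2.00 2.05
# 2 3.00 2.10
# 3 4.00 2.15
```

With one later read, caching costs slightly more. From the second later read on, it costs less.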
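
The fix for the 20-block limit can be sketched as a function that picks where the second marker goes. The helper names are hypothetical. The sketch assumes the messages alternate between user and assistant, end with the user's new message, use plain dictionaries for blocks, and that the marked message ends in a text block.

```python
import copy

LOOKBACK = 20  # the API looks among the last 20 content blocks


def as_blocks(content):
    """Turn a plain string into a one-item list of text blocks."""
    if isinstance(content, str):
        return [{"type": "text", "text": content}]
    return content


def add_second_marker(messages, ttl=None):
    """Hypothetical helper: return a copy with a marker on an earlier message."""
    marked = copy.deepcopy(messages)
    reply, previous_user = marked[-2], marked[-3]
    # Use the previous user message if the reply alone fills the lookback window.
    reply_is_long = len(as_blocks(reply["content"])) >= LOOKBACK
    target = previous_user if reply_is_long else reply
    marker = {"type": "ephemeral"}
    if ttl:
        marker["ttl"] = ttl  # match the top-level cache_control, such as "1h"
    target["content"] = as_blocks(target["content"])
    target["content"][-1]["cache_control"] = marker
    return marked


messages = [
    {"role": "user", "content": "What's the main result?"},
    {"role": "assistant", "content": "A small model matched a large one."},
    {"role": "user", "content": "How did they measure that?"},
]
marked = add_second_marker(messages, ttl="1h")
print(marked[1]["content"][-1]["cache_control"])  # {'type': 'ephemeral', 'ttl': '1h'}
```

Keep the top-level cache_control in the request too, so the newest message is still cached.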

If you still can't tell why cache_read_input_tokens dropped, use cache diagnostics on the Claude API. On every request, add a diagnostics field with the id of the previous response, or null (None in Python) on the first turn:

diagnostics={"previous_message_id": previous_response.id}

The response then says what changed since the previous request: the model, the system prompt, the tools or the messages.
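
A small helper can cover both the first turn and the later ones. This sketch assumes the null on the first turn goes in previous_message_id. The name diagnostics_for and the sample id are hypothetical, and SimpleNamespace stands in for a real response.

```python
from types import SimpleNamespace


def diagnostics_for(previous_response):
    """Hypothetical helper: build the diagnostics value for the next request."""
    # Assumption: the first turn sends None, which becomes null in JSON.
    if previous_response is None:
        return {"previous_message_id": None}
    return {"previous_message_id": previous_response.id}


print(diagnostics_for(None))  # {'previous_message_id': None}

previous_response = SimpleNamespace(id="msg_example")  # made-up id
print(diagnostics_for(previous_response))  # {'previous_message_id': 'msg_example'}
```

Save each response so the next request can point back to it.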

Key takeaways

  • Pass cache_control to messages.create() on every request to keep the newest messages cached.
  • Check cache_read_input_tokens in each response to see how much was read from the cache.
  • Resend earlier messages exactly as you first sent them.
  • If the cache often expires between your users' messages, use the one-hour cache.
  • A request with 20 or more new content blocks can break caching. Add a second cache_control to an earlier message to fix it.