Use prompt caching for system prompts and documents

Lesson 6 · 10 min

A support app that answers questions about customer returns sends Claude the store's entire returns policy along with every question. The policy is about 3,000 tokens long, while the customer's question is only about a dozen tokens. When a different customer asks something else, the app sends the entire policy again.

If you had to answer those questions yourself (without Claude), you would keep the policy open in front of you instead of getting a new copy for every customer. Prompt caching lets the API do something like that, which is quicker and much cheaper. All you do is put the policy at the start of the request, before the question, and mark where the policy ends.

Identify the part of the request you send every time

Look at the request the support app sends to Claude each time a customer asks a question. The instructions and the policy come first, and the question comes last. The instructions and the policy are the same in every request, so you want the API to store both and reuse them.

Instead of telling the API to "store the policy", you mark where the cached text should stop. The API caches everything from the start of the request up to and including the marked block, and that cached text is called the prefix. When a later request begins with exactly the same prefix, the API reads it from the cache instead of processing it again. Reading the prefix costs a fraction of the normal price.
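
Here is a toy model of that idea, not the API's real implementation. It assumes a single marker per request, and the names split_at_marker, send, and the "marked" field are hypothetical. The sketch splits a request at the marker and treats the prefix as the cache key:

```python
# Toy model only: all names here are hypothetical, not part of the API.
cache = set()


def split_at_marker(blocks):
    """Return (prefix, rest). The prefix includes the marked block."""
    for i, block in enumerate(blocks):
        if block.get("marked"):
            return blocks[: i + 1], blocks[i + 1 :]
    return [], blocks  # no marker, so nothing is cached


def send(blocks):
    """Report whether this request would write or read the prefix."""
    prefix, _rest = split_at_marker(blocks)
    if not prefix:
        return "no caching"
    key = tuple(block["text"] for block in prefix)  # exact text match
    if key in cache:
        return "read"
    cache.add(key)
    return "write"


shared = [
    {"text": "You answer questions about returns."},
    {"text": "<returns policy>", "marked": True},  # placeholder text
]
first = send(shared + [{"text": "Can I return opened headphones?"}])
second = send(shared + [{"text": "How long do refunds take?"}])
print(first, second)  # write read
```

The two questions differ, but they sit after the marker, so they never become part of the key.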

Cache a system prompt

A system prompt holds the instructions you send before the actual messages. You can write the system prompt as a list of text blocks, which gives you a place to put the marker. To mark where the cached text ends, add a field called cache_control to the last block you want to cache. In this example, that block is the store's returns policy, which the code calls POLICY:

python
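from pathlib import Path

import anthropic

client = anthropic.Anthropic()  # reads ANTHROPIC_API_KEY from the environment
POLICY = Path("policy.txt").read_text()  # hypothetical file name

response = client.messages.create(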
    model="claude-opus-5-5",
    max_tokens=4096,
    system=[
        {"type": "text", "text": "You answer questions about returns."},
        {
            "type": "text",
            "text": POLICY,  # the full returns policy
            "cache_control": {"type": "ephemeral"},  # cache up to here
        },
    ],
    messages=[
        {"role": "user", "content": "Can I return opened headphones?"}
    ],
)
print(response.usage)

The customer's question, "Can I return opened headphones?", goes in the messages, after the cache_control marker, because the question is different each time. The type field inside cache_control is required, even though ephemeral is the only cache type.

What's the actual effect of caching, and how can you tell if it's working? When a request reads the prefix from the cache, you pay less for the tokens in the prefix, and the request is quicker to process. To check that caching is working, look at the usage field in the reply. Here are example numbers for two questions in a row:

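| Field in usage                        | First question | Second question |
| ------------------------------------- | -------------- | --------------- |
| cache_creation_input_tokens (written) | 3,010          | 0               |
| cache_read_input_tokens (read)        | 0              | 3,010           |
| input_tokens (after the marker)       | 9              | 12              |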

On the first question, the prefix isn't in the cache yet. The API processes the entire prompt and writes the 3,010 tokens of the prefix to the cache as Claude starts replying. On the second question, the prefix is already in the cache, so the API reads those 3,010 tokens and writes nothing. The last row counts the tokens after the marker, which are only the customer's question.
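
You can turn that check into a few lines of code. This sketch uses the example numbers for the two questions, written as plain dictionaries for simplicity (the Python SDK exposes the same fields as attributes on response.usage). The helper name summarize is hypothetical:

```python
def summarize(usage):
    """Hypothetical helper: return (cache status, total input tokens)."""
    written = usage["cache_creation_input_tokens"]
    read = usage["cache_read_input_tokens"]
    # input_tokens leaves out cached tokens, so add all three for the total.
    total = written + read + usage["input_tokens"]
    if read:
        return "read", total
    if written:
        return "write", total
    return "not cached", total


first = {"cache_creation_input_tokens": 3010,
         "cache_read_input_tokens": 0,
         "input_tokens": 9}
second = {"cache_creation_input_tokens": 0,
          "cache_read_input_tokens": 3010,
          "input_tokens": 12}

print(summarize(first))   # ('write', 3019)
print(summarize(second))  # ('read', 3022)
```

A small input_tokens value doesn't mean the request was small. The full size of the prompt is the sum of the three fields.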

Cache documents too

Prompt caching also works for document blocks, not just the text blocks in a system prompt. In this example, the support app sends the store's returns policy and warranty as two documents in the user message. Add the cache_control marker to the last document, and put the customer's question after that document:

python
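from pathlib import Path
import anthropic

POLICY = Path("policy.txt").read_text()      # hypothetical file name
WARRANTY = Path("warranty.txt").read_text()  # hypothetical file name
content = [
    {"type": "document",
     "source": {"type": "text", "media_type": "text/plain",
                "data": POLICY}},
    {"type": "document",
     "source": {"type": "text", "media_type": "text/plain",
                "data": WARRANTY},
     "cache_control": {"type": "ephemeral"}},  # cache up to here
    {"type": "text", "text": "Can I return opened headphones?"},
]
messages = [{"role": "user", "content": content}]
response = anthropic.Anthropic().messages.create(
    model="claude-opus-5-5", max_tokens=4096, messages=messages
)
print(response.usage)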

One marker is enough for both documents, because the API caches everything from the start of the request through the marked document. If the request also has a system prompt, the API caches the system prompt too. A request's parts always come in the same order: tools, then the system prompt, then the messages. So the system prompt comes before the marked document and doesn't need its own marker.
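
To see which blocks one marker covers, you can line the parts up in that order and cut after the marked block. This is a rough sketch of the ordering rule, not the API's own code. It assumes the system prompt and every message use lists of blocks, and the helper names cached_prefix and document are hypothetical:

```python
def cached_prefix(request):
    """Hypothetical helper: list the blocks up to the last marker."""
    # Fixed order: tools, then the system prompt, then the messages.
    blocks = list(request.get("tools", [])) + list(request.get("system", []))
    for message in request["messages"]:
        blocks += message["content"]
    marked = [i for i, block in enumerate(blocks) if "cache_control" in block]
    return blocks[: marked[-1] + 1] if marked else []


def document(text):
    """Hypothetical helper: wrap plain text in a document block."""
    return {"type": "document",
            "source": {"type": "text", "media_type": "text/plain",
                       "data": text}}


request = {
    # The system prompt has no marker of its own.
    "system": [{"type": "text", "text": "You answer questions about returns."}],
    "messages": [{"role": "user", "content": [
        document("<returns policy>"),  # placeholder text
        {**document("<warranty>"), "cache_control": {"type": "ephemeral"}},
        {"type": "text", "text": "Can I return opened headphones?"},
    ]}],
}

prefix = cached_prefix(request)
print([block["type"] for block in prefix])  # ['text', 'document', 'document']
```

The prefix holds the system prompt and both documents. Only the question is left out.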

Quick check

A fire inspector has written 30 inspection reports. Your app asks Claude to check each report against a long fire safety manual, and it sends a separate request for each report. The manual is in the system prompt and has the cache_control marker. The cache is empty when the app sends the first request. What is the earliest moment the other requests can read the cache?

Keep text that changes out of the cache

The API reads the cache only when the prefix is exactly the same as last time. If any text in the prefix changes, the API writes a new prefix to the cache instead of reading the old one.

For example, the support app might add the customer's name and recent orders to the start of the system prompt, so Claude can personalize the answer. Each customer has a different name and different orders, so each customer's requests have a different prefix. The API can't reuse the cached policy from one customer to the next. To fix this, put the customer's name and orders after the marker, next to the customer's question.
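
One way to make that fix is sketched here. The function names and the customer details are made up for illustration. In both layouts the marker is on the last system block, so comparing the system lists shows whether two customers share a prefix:

```python
POLICY = "<returns policy>"  # placeholder for the full policy
MARKER = {"type": "ephemeral"}


def details_before_marker(details, question):
    """Hypothetical layout: customer details end up inside the prefix."""
    return {
        "system": [
            {"type": "text", "text": details},
            {"type": "text", "text": POLICY, "cache_control": MARKER},
        ],
        "messages": [{"role": "user", "content": question}],
    }


def details_after_marker(details, question):
    """Hypothetical layout: customer details travel with the question."""
    return {
        "system": [
            {"type": "text", "text": POLICY, "cache_control": MARKER},
        ],
        "messages": [{"role": "user", "content": f"{details}\n\n{question}"}],
    }


def same_prefix(build):
    """Build requests for two made-up customers and compare the prefixes."""
    a = build("Name: Ana. Orders: headphones.", "Can I return them?")
    b = build("Name: Ben. Orders: a kettle.", "Is the refund in cash?")
    return a["system"] == b["system"]


print(same_prefix(details_before_marker))  # False
print(same_prefix(details_after_marker))   # True
```

Claude sees the customer's details in both layouts, but only the second layout lets customers share the cached policy.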

In the interactive below, the support app sends one request for each of two customers. Move the marker and the customer's name and orders, and see what the second request does.

[Interactive: two customer requests with a movable marker, name, and orders]

Check that caching will save you money

Prompt caching is for long text, so each model has a minimum prefix length. The minimum is 512 tokens on Claude Opus 5.5, and as high as 4,096 tokens on some older models. If your prefix is shorter than the minimum, Claude answers the request as usual, without caching. You can tell because both cache numbers in usage are 0.
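
This small sketch estimates what usage might look like on a first request. The helper first_request_usage is hypothetical, and the 300-token prefix is a made-up example. The other numbers come from this lesson:

```python
def first_request_usage(prefix_tokens, rest_tokens, minimum):
    """Hypothetical estimate of usage when the cache starts empty."""
    cached = prefix_tokens >= minimum
    return {
        "cache_creation_input_tokens": prefix_tokens if cached else 0,
        "cache_read_input_tokens": 0,  # nothing to read on a first request
        # Without caching, the whole prompt counts as normal input.
        "input_tokens": rest_tokens if cached else prefix_tokens + rest_tokens,
    }


too_short = first_request_usage(300, 9, minimum=512)
long_enough = first_request_usage(3010, 9, minimum=512)
older_model = first_request_usage(3010, 9, minimum=4096)

print(too_short["cache_creation_input_tokens"])    # 0
print(long_enough["cache_creation_input_tokens"])  # 3010
print(older_model["cache_creation_input_tokens"])  # 0
```

The same 3,010-token prefix clears a 512-token minimum but falls short of a 4,096-token minimum, so check usage again when you switch models.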

Time also matters. By default, the cache expires five minutes after the start of the most recent request that used it. Each read restarts the five minutes. If more than five minutes go by without a request that uses the prefix, the next one writes the prefix to the cache again.
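
The timer rule can be sketched as a short simulation. The function simulate and the start times are hypothetical. The sketch assumes every request has the same prefix:

```python
def simulate(start_minutes, lifetime=5):
    """Hypothetical model: label each request as a cache write or read."""
    results = []
    last_used = None
    for start in start_minutes:
        # A gap of more than `lifetime` minutes means a new write.
        alive = last_used is not None and start - last_used <= lifetime
        results.append("read" if alive else "write")
        last_used = start  # writes and reads both restart the timer
    return results


print(simulate([0, 3, 7, 13]))  # ['write', 'read', 'read', 'write']
```

The request at minute 7 reads the cache because the read at minute 3 restarted the timer. The request at minute 13 comes six minutes after the previous one, so it writes again.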

Writing to the cache costs a little extra, but reading from the cache saves a lot. A write costs 25% more than normal input. A read costs 10% of the normal price on most models, and less on some newer ones, such as 2.5% on Claude Fable 5.2 and Claude Fable 5.1, and 5% on Claude Opus 5.5 and Claude Sonnet 5.5. The extra cost of the write is worth paying if later requests read the prefix. Even one read is enough to save money, and every read after that saves more. If you send the prefix only once, you pay extra for the write and save nothing.
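
The arithmetic is easy to check. This sketch sets the normal price of the prefix to 1 and uses the rates above: 1.25 for a write and 0.10 for a read. It assumes one write followed only by reads, and the helper prefix_cost is hypothetical:

```python
def prefix_cost(requests, write_rate=1.25, read_rate=0.10):
    """Hypothetical helper: return (cached, uncached) cost of the prefix.

    Costs are in units of the normal price of sending the prefix once.
    Assumes the first request writes and every later request reads.
    """
    cached = write_rate + read_rate * (requests - 1)
    uncached = 1.0 * requests
    return cached, uncached


for n in (1, 2, 10):
    cached, uncached = prefix_cost(n)
    print(f"{n}: {cached:.2f} with caching, {uncached:.2f} without")
# 1: 1.25 with caching, 1.00 without
# 2: 1.35 with caching, 2.00 without
# 10: 2.15 with caching, 10.00 without
```

For a model with cheaper reads, pass its rate, such as read_rate=0.05 for a 5% read price.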

Quick check

A bank's help app caches its long system prompt, with the default settings. One request writes the cache at 9:00. Three more start at 9:04, 9:08, and 9:12, all with the same system prompt. At what times does a request read the cache?

Key takeaways

  • Put the instructions and documents you send every time at the start of the request. Put anything that changes, like the customer's question, at the end.
  • Add cache_control to the last block you want to cache.
  • Check usage for a write on the first request and reads on later ones.
  • Caching pays when the prefix is long enough and is read again within five minutes.