Check a request's size and cost before you send it

Lesson 5 · 8 min

A company has an app that summarizes PDFs. People upload any PDF they like, and the app sends it to Claude with a request for a summary. One person uploads a two-page memo, and the next a 500-page manual, so the app can't predict how long each request will be. A request that's too long for the model fails. And the longer a request is, the more it costs, so the company wants to cap what one summary can cost.

The API can count a request's tokens before the PDF-summarizing app sends it. With that count, the app can stop a request that won't fit the model or would cost too much for one summary.

Counting the exact request you plan to send

Token counting is one API call, client.messages.count_tokens(). The call takes the same model and messages as the request you plan to send, and returns the number of input tokens in that request.

For example, the PDF-summarizing app counts the user's PDF plus the line "Please summarize this document," using the same model that will write the summary. The model matters because models don't all split text into tokens the same way, so the same PDF can come to a different number of tokens on a different model.

The number of input tokens that count_tokens() returns covers everything you pass to it: the system prompt, the messages with their files, and any tools. So if the real request has a system prompt or tools, pass those to count_tokens() too.
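One way to be sure you count the exact request is to build its arguments once and reuse them for both calls. Here is a minimal sketch, assuming client is an Anthropic Python SDK client. The helper names build_request() and count_input_tokens() are made up for this example.

```python
import base64


def build_request(pdf_bytes, model, system=None, tools=None):
    """Hypothetical helper: build the arguments shared by counting and sending."""
    pdf_data = base64.standard_b64encode(pdf_bytes).decode("ascii")
    request = {
        "model": model,
        "messages": [
            {
                "role": "user",
                "content": [
                    {
                        "type": "document",
                        "source": {
                            "type": "base64",
                            "media_type": "application/pdf",
                            "data": pdf_data,
                        },
                    },
                    {"type": "text", "text": "Please summarize this document."},
                ],
            }
        ],
    }
    # A system prompt and tools add input tokens, so include them when present.
    if system is not None:
        request["system"] = system
    if tools is not None:
        request["tools"] = tools
    return request


def count_input_tokens(client, request):
    """Hypothetical helper: client is assumed to be an Anthropic SDK client."""
    return client.messages.count_tokens(**request).input_tokens
```

The dictionary leaves out max_tokens because only the sending call needs it. After counting, the app could send the same request with client.messages.create(max_tokens=4096, **request).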

Token counting is free. Token counting and sending messages also have separate rate limits, so counting doesn't use up your limit for sending messages.

When token counting can't count a request

Token counting can't count a file sent by URL or by file ID. So give count_tokens() the file as base64 instead. The real request can still send the file by URL or by file ID.
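In practice, that means building two versions of the messages that differ only in how the file is attached. The sketch below shows one way, assuming the app still has the PDF's bytes. The helper names are made up for this example, and the shape of the file ID source is an assumption to check against the Files API documentation.

```python
import base64


def pdf_messages(source):
    """Hypothetical helper: wrap a file source in the summarization request."""
    return [
        {
            "role": "user",
            "content": [
                {"type": "document", "source": source},
                {"type": "text", "text": "Please summarize this document."},
            ],
        }
    ]


def messages_for_counting(pdf_bytes):
    """Attach the PDF as base64, the form token counting can count."""
    data = base64.standard_b64encode(pdf_bytes).decode("ascii")
    return pdf_messages(
        {"type": "base64", "media_type": "application/pdf", "data": data}
    )


def messages_for_sending(file_id):
    """Attach the same PDF by file ID (assumed source shape)."""
    return pdf_messages({"type": "file", "file_id": file_id})
```

Because both versions go through pdf_messages(), the prompt text stays the same in the request you count and the request you send.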

Quick check

A law firm has an app that uses Claude to answer questions about contracts. The app sends each contract by its file ID. How can the app count a request's tokens before sending the request?

Sending only requests under a token limit you set

Without token counting, the PDF-summarizing app learns that a PDF is too long only when the request fails. And the app sends every PDF that fits the model, however much the summary costs.

With token counting, the PDF-summarizing app calls count_tokens() on each request before sending it. The app sends the request only if the count is under a limit you set. Otherwise, the app asks the user for a shorter file. The code below shows that check:

python
MAX_INPUT_TOKENS = 200_000  # your limit

# messages is the request to summarize the user's PDF
count = client.messages.count_tokens(model="claude-opus-5-5", messages=messages)

if count.input_tokens > MAX_INPUT_TOKENS:
    print("This file is too long. Try a shorter one.")
else:
    response = client.messages.create(
        model="claude-opus-5-5", max_tokens=4096, messages=messages
    )

You pick the limit from two numbers that the models overview page gives for each model:

  • Context window: the most tokens a model can take in one request, including Claude's answer. Claude Opus 5.5 has a context window of 1 million tokens. Your limit needs to stay below the context window, with room for Claude's answer.
  • Price: the price for each million input tokens. A limit of 200,000 tokens is a fifth of a million, so the input of one request to Claude Opus 5.5 costs no more than about a fifth of that price.
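Each of those two numbers gives a ceiling, and the limit is the smaller one. Here is a minimal sketch of that arithmetic. The helper name pick_token_limit() is made up, and the price of 500 cents per million input tokens is a placeholder, not a real price.

```python
def pick_token_limit(context_window, max_output_tokens,
                     price_cents_per_million, budget_cents):
    """Hypothetical helper: return an input-token limit that fits and is affordable."""
    # Ceiling 1: leave room in the context window for Claude's answer.
    fits = context_window - max_output_tokens
    # Ceiling 2: the most input tokens the budget can pay for.
    affordable = budget_cents * 1_000_000 // price_cents_per_million
    return min(fits, affordable)


# Placeholder price: 500 cents per million input tokens.
print(pick_token_limit(1_000_000, 4096, 500, 100))    # 200000 (the budget decides)
print(pick_token_limit(1_000_000, 4096, 500, 1_000))  # 995904 (the context window decides)
```

The budget here covers only the input. The sketch works in whole cents to avoid rounding errors.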

Why switching models means counting again

Each time the PDF-summarizing app calls count_tokens(), it names a model in the call, such as model="claude-opus-5-5". The count that comes back is right only for that model, because models don't all split text into tokens the same way. For example, Claude Opus 4.7 and later models can produce up to about 35 percent more tokens than earlier models for the same text.

So when the PDF-summarizing app moves to another model, the app needs to count each request with the new model. A PDF that was under the app's token limit on the old model can be over that limit on the new model.
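For example, a hypothetical PDF that counts 160,000 tokens on the old model would come to 160,000 × 1.35 = 216,000 tokens if the new model produced 35 percent more, which is over a 200,000-token limit. One way to avoid counting with the wrong model is to name the model once and pass it to both calls. Here is a minimal sketch, assuming client is an Anthropic Python SDK client. The helper name send_if_under_limit() is made up for this example.

```python
def send_if_under_limit(client, model, messages, max_input_tokens=200_000):
    """Hypothetical helper: count and send with the same model.

    Returns the response, or None when the request is not under the limit.
    client is assumed to be an Anthropic SDK client.
    """
    # The same model variable goes to both calls, so they can't drift apart.
    count = client.messages.count_tokens(model=model, messages=messages)
    if count.input_tokens >= max_input_tokens:
        return None
    return client.messages.create(model=model, max_tokens=4096, messages=messages)
```

With this shape, changing the model name in one place changes both the counting call and the sending call.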

Quick check

A research company has an app that summarizes reports its users upload. Before sending each report, the app calls count_tokens() and sends the report only if it's under 200,000 tokens. The company now switches the app's requests to a newer model. What else needs to change in the app?

Key takeaways

  • When you can't predict how long a request will be, count its tokens first and send it only if it's under your token limit, because that stops requests that would fail or cost too much.
  • Give count_tokens() files as base64, even if the real request sends them by URL or by file ID, because token counting can't count a file sent that way.
  • Count each request with the model that will answer it, and count again when you switch models, because models don't all split text into tokens the same way.