Claude Academy
Quiz 1 of 1 · Give Claude the right context
Course quiz
Quiz · 10 min

Put a file in a request
  Send Claude an image or a PDF
  Reuse a file with the Files API

Answers that point to their sources
  Show where Claude's answers about your documents come from
  Send Claude only the documents that match a user's question

Count, cache, and batch
  Check a request's size and cost before you send it
  Use prompt caching for system prompts and documents
  Cache a conversation that has many turns
  Send Claude hundreds of requests in one batch

Keep an agent inside its context window
  Use tokens efficiently so your AI agent can finish long tasks
  Use server-side compaction to keep your AI agent working on long tasks
  Use the memory tool to save details your AI agent needs later

Quiz
  Course quiz
Completion badge