Use tokens efficiently so your AI agent can finish long tasks

Lesson 9 · 10 min

Your AI agent sends Claude a new request each time Claude uses a tool. A long task, such as finding out why more payments are failing in an online store, takes many tool calls. Each request includes every earlier tool call and result, so each request is bigger than the last. To make sure the agent can finish a long task, keep each request smaller than Claude's context window, which is the most tokens Claude can work with at once.
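
Here's a rough sketch of how fast requests can grow. All three token counts are made-up numbers for illustration, and `request_sizes` is a hypothetical helper. It assumes every tool call adds the same number of tokens, which a real task won't do exactly:

```python
def request_sizes(base_tokens, tokens_per_call, num_calls):
    """Return the size of the request sent after each tool call (hypothetical helper)."""
    # Each request resends the base prompt plus every call and result so far.
    return [base_tokens + tokens_per_call * n for n in range(1, num_calls + 1)]


# Assumed numbers, for illustration only.
BASE_TOKENS = 20_000      # prompt and tool definitions
TOKENS_PER_CALL = 8_000   # one tool call plus its result
CONTEXT_WINDOW = 200_000  # check the real limit for your model

sizes = request_sizes(BASE_TOKENS, TOKENS_PER_CALL, num_calls=30)

# Find the first tool call after which the request no longer fits.
first_too_big = next(
    n for n, size in enumerate(sizes, start=1) if size > CONTEXT_WINDOW
)
print(first_too_big, sizes[first_too_big - 1])  # 23 204000
```

With these numbers, a task that needs 30 tool calls runs out of room after call 23.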

Three features can make your agent's requests smaller: tool search, context editing and programmatic tool calling. Which feature should you use first? Each feature cuts something different from what Claude reads. Tool search cuts the tool definitions that tell Claude what each tool does. Context editing cuts the tool results Claude no longer needs. Programmatic tool calling cuts the tool results Claude never needed to read.

So start with the feature that matches where your agent's tokens go, then add the others if they fit too.

Choose the feature that fits your agent

Find the row that describes your agent:

| If your agent | Use | What the feature does |
| --- | --- | --- |
| Has 10 or more tools, and most aren't needed in every request | Tool search | Keeps tool definitions out of what Claude reads until Claude looks one up |
| Runs long tasks full of tool results it no longer needs | Context editing (in beta) | Replaces the oldest tool results with placeholder text once a request passes a token count you choose |
| Calls tools many times, and a simple rule could decide which results to keep | Programmatic tool calling | Has Claude write code that calls your tools, so only the code's final result reaches Claude |
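
One way to read those rows is as three separate checks, so an agent can match more than one. In this sketch, `features_that_fit` and its parameters are hypothetical, and it assumes "most aren't needed" means a request uses fewer than half of the tools:

```python
def features_that_fit(num_tools, tools_per_request, has_stale_results, rule_can_filter):
    """Return every feature whose row describes the agent (hypothetical helper)."""
    features = []
    # Assumption: "most aren't needed" means fewer than half are used per request.
    if num_tools >= 10 and tools_per_request < num_tools / 2:
        features.append("tool search")
    # Old results pile up over a long task.
    if has_stale_results:
        features.append("context editing")
    # Many calls, and a simple rule decides which results to keep.
    if rule_can_filter:
        features.append("programmatic tool calling")
    return features


# A made-up agent: 12 tools, 2 used per request, long tasks, no filtering rule.
picked = features_that_fit(12, 2, has_stale_results=True, rule_can_filter=False)
print(picked)  # ['tool search', 'context editing']
```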

Here's how each feature helps an AI agent that finds out why more payments are failing in an online store. The store runs on 30 small programs called services, such as one for search and one for payments. The agent has 60 tools, such as tools for GitHub and Slack.

Tool search

Without tool search, every request carries the definitions of all 60 tools. Most requests need only 2 or 3 of those tools. With tool search, Claude looks up the GitHub tools only when it needs to open an issue about the bug. Only those tools' definitions are added to what Claude reads.
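
This small sketch shows the idea. It uses plain keyword matching as a stand-in for the real search, which works differently. The tool list, the `search_tools` helper and the 300 tokens per definition are all assumptions for illustration:

```python
# Hypothetical tools that Claude doesn't read until it looks them up.
hidden_tools = {
    "create_github_issue": "Open an issue in a GitHub repository",
    "list_github_issues": "List open issues in a GitHub repository",
    "send_slack_message": "Post a message to a Slack channel",
    "read_log_file": "Read one log file from a service",
}


def search_tools(query, tools):
    """Return the tools whose description shares a word with the query."""
    # Keyword overlap is a simplified stand-in for the real search.
    words = set(query.lower().split())
    return [
        name
        for name, description in tools.items()
        if words & set(description.lower().split())
    ]


loaded = search_tools("github", hidden_tools)
print(loaded)  # ['create_github_issue', 'list_github_issues']

TOKENS_PER_DEFINITION = 300  # assumed average size of one definition
without_search = 60 * TOKENS_PER_DEFINITION
with_search = len(loaded) * TOKENS_PER_DEFINITION
print(without_search, with_search)  # 18000 600
```

The second number leaves out the tokens the lookup itself uses, so a real saving would be a little smaller.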

To turn on tool search, add one more tool to your tools list: the tool_search_tool_bm25_20251119 tool that Anthropic provides. Claude uses this tool to look up your other tools. Then add "defer_loading": True to the definition of each tool Claude should look up:

```python
tools = [
    # The tool Claude uses to look up your other tools.
    {"type": "tool_search_tool_bm25_20251119", "name": "tool_search_tool_bm25"},
    {
        "name": "create_github_issue",
        "description": "Open an issue in a GitHub repository",
        "input_schema": {
            "type": "object",
            "properties": {"title": {"type": "string"}},
        },
        # Claude reads this definition only after it looks the tool up.
        "defer_loading": True,
    },
]
```

Tool search trades a little speed for fewer tokens, because Claude has to look a tool up before it can use the tool. So don't add defer_loading to the tools Claude uses in almost every request. The tool search docs suggest leaving it off your 3 to 5 most-used tools so they stay loaded. Claude reads the definition of any tool without defer_loading in every request, so leaving the field out is enough. You don't need to set it to False.
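
If you keep a record of which tools your agent calls, you could pick the tools to keep loaded from that record. In this sketch, the `defer_rarely_used` helper, the call history and every tool name except create_github_issue are hypothetical:

```python
from collections import Counter

SEARCH_TOOL = {"type": "tool_search_tool_bm25_20251119", "name": "tool_search_tool_bm25"}


def defer_rarely_used(tools, call_history, keep_loaded=3):
    """Defer every tool except the most-called ones (hypothetical helper)."""
    most_used = {name for name, _ in Counter(call_history).most_common(keep_loaded)}
    result = [SEARCH_TOOL]
    for tool in tools:
        if tool["name"] in most_used:
            result.append(dict(tool))  # no defer_loading field: always loaded
        else:
            result.append({**tool, "defer_loading": True})
    return result


# Hypothetical tools with placeholder descriptions and empty schemas.
names = ["read_log_file", "get_failure_rate", "search_code",
         "create_github_issue", "send_slack_message"]
my_tools = [
    {"name": n, "description": n.replace("_", " "),
     "input_schema": {"type": "object", "properties": {}}}
    for n in names
]

# Made-up record of past tool calls.
history = (["read_log_file"] * 12 + ["get_failure_rate"] * 8
           + ["search_code"] * 5 + ["create_github_issue"])

tools = defer_rarely_used(my_tools, history)
deferred = [t["name"] for t in tools if t.get("defer_loading")]
print(deferred)  # ['create_github_issue', 'send_slack_message']
```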

Context editing

While investigating, the agent reads log files one at a time. Claude reads one log and decides whether the log explains the failed payments. Then Claude moves on to the next log. Each new request resends the full text of every log Claude has already read. So by the 20th log, each request carries the text of 19 logs that Claude no longer needs.

Context editing clears out old tool results, which in this case are the logs. You pick a token count, or use the default of 100,000. When a request grows past that count, the API replaces the oldest tool results with a short note saying each result was removed. The API leaves the most recent few results as they are.
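
Here's a sketch of what the setting might look like, plus a local imitation of what the API does with it. The field names and the `clear_tool_uses_20250919` type are assumptions to check against the current context editing docs, since the feature is in beta. The placeholder text, the 4-characters-per-token estimate and the helper functions are made up for illustration:

```python
# Assumed request setting: check these names against the current docs.
context_management = {
    "edits": [
        {
            "type": "clear_tool_uses_20250919",
            "trigger": {"type": "input_tokens", "value": 100_000},
            "keep": {"type": "tool_uses", "value": 3},
        }
    ]
}

PLACEHOLDER = "[tool result removed]"  # made-up placeholder text


def estimate_tokens(results):
    """Rough estimate that assumes about 4 characters per token."""
    return sum(len(text) // 4 for text in results)


def clear_old_results(results, trigger, keep):
    """Simplified local imitation of the clearing step, not the API's own code."""
    if estimate_tokens(results) <= trigger:
        return list(results)  # still under the count: change nothing
    cutoff = max(len(results) - keep, 0)
    return [PLACEHOLDER] * cutoff + results[cutoff:]


# 20 fake logs of about 6,000 tokens each, so about 120,000 tokens in total.
logs = [f"log {n}: " + "x" * 24_000 for n in range(1, 21)]

edit = context_management["edits"][0]
edited = clear_old_results(logs, edit["trigger"]["value"], edit["keep"]["value"])
print(edited.count(PLACEHOLDER))  # 17
```

In a real agent you would only send the setting with your request. The API does the clearing, so you don't write that step yourself.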

Programmatic tool calling

The payments service might not be the only one failing. To check, Claude makes one tool call per service to find out how often each of the 30 services fails. Without programmatic tool calling, your agent adds each result to the next request like any other tool result. So all 30 results end up in every request after that. With programmatic tool calling, Claude writes a few lines of code that make the 30 calls. The code sorts the results and keeps the top 3. Claude reads only those 3 results.
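
The code Claude writes could look roughly like this sketch. The `get_failure_rate` function is a hypothetical stand-in for your real tool and returns made-up numbers. The service names are placeholders too:

```python
def get_failure_rate(service):
    """Hypothetical stand-in for the real tool. Returns a made-up rate."""
    number = int(service.split("-")[1])
    return (number * 7 % 30) / 100


services = [f"service-{n}" for n in range(1, 31)]  # placeholder names

# Make all 30 calls. These results stay inside the code.
rates = {service: get_failure_rate(service) for service in services}

# Sort from highest failure rate to lowest and keep the top 3.
top_three = sorted(rates.items(), key=lambda pair: pair[1], reverse=True)[:3]

# Only this printed output would reach Claude.
print(top_three)  # [('service-17', 0.29), ('service-4', 0.28), ('service-21', 0.27)]
```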

Claude writes the code before any tool runs. So to decide whether programmatic tool calling fits, ask one question: could you write a rule for the results before seeing them? If yes, programmatic tool calling fits. "Keep the 3 services that fail most" is that kind of rule. If no, programmatic tool calling is a weaker fit because Claude has to read each result to decide what to do next. Reading the logs is a case like this, since each log tells Claude which log to read next.
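
This sketch shows why the logs are different: the loop can't pick its next call until Claude has read the last result. The log names and contents are made up, and `claude_picks_next_log` is a hypothetical stand-in that returns canned answers where Claude would use its judgment:

```python
# Made-up log files.
LOGS = {
    "payments.log": "timeout while calling the fraud check",
    "fraud.log": "could not reach the database",
    "database.log": "disk full",
}


def claude_picks_next_log(text):
    """Hypothetical stand-in for a request to Claude, with canned answers."""
    canned = {
        "timeout while calling the fraud check": "fraud.log",
        "could not reach the database": "database.log",
        "disk full": None,  # cause found, so stop reading
    }
    return canned[text]


def investigate(first_log):
    """Follow the logs, asking Claude after each one. Returns the logs read."""
    logs_read = []
    current = first_log
    while current is not None:
        logs_read.append(current)
        # The full text goes to Claude, because Claude decides the next step.
        current = claude_picks_next_log(LOGS[current])
    return logs_read


path = investigate("payments.log")
print(path)  # ['payments.log', 'fraud.log', 'database.log']
```

In a real investigation you couldn't write those canned answers ahead of time, so every log still has to reach Claude.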

Quick check

Your AI agent answers questions about a codebase. It has 70 tools, but Claude uses only 2 or 3 of them for each question. Which feature should you add first?

Use more than one feature

Tool search, context editing and programmatic tool calling work together because each one cuts something different. The payments agent could use all three features. Tool search would keep most of its 60 tool definitions out of what Claude reads. Context editing would clear the logs Claude no longer needs. Programmatic tool calling would pass Claude only the 3 services that fail most.
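
One request for the payments agent might combine the three features like this sketch, which builds the request but doesn't send it. The model ID is a placeholder, and `read_log_file` and `get_failure_rate` are hypothetical tools:

```python
# Code execution tool version, also used as the allowed_callers value.
CODE_EXECUTION = "code_execution_20260521"


def string_input(field):
    """Hypothetical helper: schema for a tool that takes one string."""
    return {"type": "object", "properties": {field: {"type": "string"}}}


request = {
    "model": "YOUR_MODEL_ID",  # placeholder
    "max_tokens": 4096,
    "messages": [{"role": "user", "content": "Why are more payments failing?"}],
    "tools": [
        # Tool search: lets Claude look up deferred tools.
        {"type": "tool_search_tool_bm25_20251119", "name": "tool_search_tool_bm25"},
        # Programmatic tool calling: runs the code Claude writes.
        {"type": CODE_EXECUTION, "name": "code_execution"},
        {
            # Hypothetical tool used often, so it stays loaded.
            "name": "read_log_file",
            "description": "Read one log file from a service",
            "input_schema": string_input("path"),
        },
        {
            # Hypothetical tool that Claude's code calls.
            "name": "get_failure_rate",
            "description": "Return how often a service fails",
            "input_schema": string_input("service"),
            "allowed_callers": [CODE_EXECUTION],
        },
        {
            # Rarely used, so Claude looks it up when needed.
            "name": "create_github_issue",
            "description": "Open an issue in a GitHub repository",
            "input_schema": string_input("title"),
            "defer_loading": True,
        },
    ],
    # Context editing with default settings (in beta).
    "context_management": {"edits": [{"type": "clear_tool_uses_20250919"}]},
}

by_name = {tool["name"]: tool for tool in request["tools"]}
print(len(by_name))  # 5
```

Each feature has its own place in the request, so you can add or remove one without changing the others. Because context editing is in beta, the request also needs the `context-management-2025-06-27` beta header.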

Quick check

Your AI agent answers 50 customer emails one after another in one long task. For each email, a tool returns 200 past support tickets. Only the 5 newest tickets help Claude answer that email. After Claude answers an email, Claude doesn't need that email's tickets again. Which features should the agent use?

Key takeaways

  • Every tool call adds to each later request, so a long task can outgrow Claude's context window.
  • Tool search, context editing and programmatic tool calling each cut something different from what Claude reads.
  • When your agent has many tools but uses only a few in each request, use tool search.
  • When a long task fills each request with tool results Claude no longer needs, use context editing.
  • When you could write a rule for the tool results before seeing them, use programmatic tool calling.
  • You can use all three features together.