Send Claude only the documents that match a user's question

Lesson 4, 9 min

An online store sells kitchen appliances, such as blenders. The store has a help center with thousands of articles, and an app that uses Claude to answer customers' questions. Sending all those articles each time a customer asks something would make every request slow and expensive. So when a customer asks "How do I return an order?", the app first searches the help center for articles about returns. Then the app sends Claude only the few articles it found, along with the customer's question. Retrieving the articles that match a customer's question and having Claude answer from them is called retrieval-augmented generation, or RAG.
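
The search step can be sketched with a tiny help center held in a list. This is a minimal sketch, assuming simple word matching as a stand-in for a real search engine. The names ARTICLES, STOP_WORDS, keywords, and search are hypothetical, and so are the two blender articles.

```python
import re

# Assumption: a three-article stand-in for the help center.
ARTICLES = [
    {"title": "How to return an item",
     "text": "Start a return from the Orders page. Returns are free."},
    {"title": "Cleaning your blender",  # hypothetical article
     "text": "Rinse the jar with warm water."},
    {"title": "Blender speed settings",  # hypothetical article
     "text": "Use low speed for soups."},
]
STOP_WORDS = {"a", "an", "do", "how", "i", "the", "to"}  # too common to match on


def keywords(text):
    """Return the lowercase words in text, minus the stop words."""
    return set(re.findall(r"[a-z]+", text.lower())) - STOP_WORDS


def search(question, limit=3):
    """Return up to limit articles that share words with the question, best first."""
    terms = keywords(question)
    scored = [(len(terms & keywords(a["title"] + " " + a["text"])), a) for a in ARTICLES]
    matches = [pair for pair in scored if pair[0] > 0]
    matches.sort(key=lambda pair: pair[0], reverse=True)
    return [article for _, article in matches[:limit]]


found = search("How do I return an order?")
print([a["title"] for a in found])  # ['How to return an item']
```

Only the articles in found would go to Claude. The blender articles stay out of the request.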

The customer also wants to see which articles the answer came from, to read more or double-check it. With citations, Claude's answer comes with the title and source of each article it used. In this store's app, the source is the article's web address. So next to "You can start a return from the Orders page," the app can show a link to the article "How to return an item."

Sending each document with its title and source

The store's app searches the help center for "How do I return an order?" and finds two articles:

  • How to return an item at help.example.com/returns: "Start a return from the Orders page. Returns are free."
  • When you get your refund at help.example.com/refunds: "Refunds arrive within 5 business days."

The store's app sends each article to Claude in a search result block, along with the article's title and web address. The search result block for the article "How to return an item" looks like this:

```python
{
    "type": "search_result",
    "source": "help.example.com/returns",  # the article's web address
    "title": "How to return an item",  # the article's title
    "content": [  # the article's text
        {"type": "text", "text": "Start a return from the Orders page. Returns are free."}
    ],
    "citations": {"enabled": True},  # gets you citations
}
```

Claude cites a search result only if citations are enabled on it, so every search result needs "citations": {"enabled": True}. The setting must match across all the search results in a request: if some have citations enabled and others don't, the API returns an error.
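
An app can catch that mistake before it sends the request. This is a minimal sketch, assuming the search results are plain dictionaries. The helper missing_citations is hypothetical and isn't part of any SDK.

```python
def missing_citations(search_results):
    """Hypothetical helper: list the titles of results without citations enabled."""
    return [
        result["title"]
        for result in search_results
        # A result with no "citations" key counts as not enabled.
        if not result.get("citations", {}).get("enabled", False)
    ]


# Only the fields the check reads are shown here.
results = [
    {"title": "How to return an item", "citations": {"enabled": True}},
    {"title": "When you get your refund"},  # citations left out by mistake
]
print(missing_citations(results))  # ['When you get your refund']
```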

The store's app sends Claude the customer's question and a search result block for each article it found, all in one user message. The question doesn't need extra words such as "cite your sources." Claude adds a citation on its own wherever its answer uses a search result.
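
Building that user message might look like the following sketch. It assumes the app's search returns each article as a dictionary with url, title, and text keys. The helpers to_search_result and build_message are hypothetical, and putting the question last is a choice made for this example.

```python
def to_search_result(article):
    """Hypothetical helper: wrap one article in a search result block."""
    return {
        "type": "search_result",
        "source": article["url"],
        "title": article["title"],
        "content": [{"type": "text", "text": article["text"]}],
        "citations": {"enabled": True},  # set in one place, so every result matches
    }


def build_message(question, articles):
    """Hypothetical helper: one user message with the articles, then the question."""
    content = [to_search_result(article) for article in articles]
    content.append({"type": "text", "text": question})
    return {"role": "user", "content": content}


# Assumption: the app's search returns articles in this shape.
articles = [
    {"url": "help.example.com/returns", "title": "How to return an item",
     "text": "Start a return from the Orders page. Returns are free."},
    {"url": "help.example.com/refunds", "title": "When you get your refund",
     "text": "Refunds arrive within 5 business days."},
]
message = build_message("How do I return an order?", articles)
print([block["type"] for block in message["content"]])
# ['search_result', 'search_result', 'text']
```

The app would then send [message] as the messages list in its request to Claude.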

What a citation from a search result contains

The API responds with Claude's answer split into text blocks. A text block that uses a search result also has a citations list. For the question "How do I return an order?", one text block looks like this:

```python
{
    "type": "text",
    "text": "You can start a return from the Orders page.",  # Claude's words
    "citations": [
        {
            "type": "search_result_location",
            "source": "help.example.com/returns",  # where to link
            "title": "How to return an item",  # the link's label
            "cited_text": "Start a return from the Orders page. Returns are free.",  # the quote
            # ...plus a few fields that locate the quote in your search results
        }
    ],
}
```

The store's app uses each citation's source field to link to the article and its title field to label the link. For example, the app can show the customer an answer like this, where each title in parentheses is a link:

You can start a return from the Orders page (How to return an item). Your refund arrives within 5 business days (When you get your refund).
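
One way to produce that answer as HTML is sketched here. It assumes the text blocks are plain dictionaries and that each source needs https:// added in front. The helper render is hypothetical, and the sample blocks are written by hand with only the citation fields the helper reads.

```python
from html import escape


def render(blocks):
    """Hypothetical helper: join text blocks into HTML, linking each cited article."""
    parts = []
    for block in blocks:
        text = block["text"]
        # Keyed by source, so an article cited twice in a block gets one link.
        links = {c["source"]: c["title"] for c in block.get("citations") or []}
        if not links:
            parts.append(escape(text))
            continue
        # Assumption: sources have no scheme, so add https://.
        anchors = ", ".join(
            f'<a href="https://{escape(source)}">{escape(title)}</a>'
            for source, title in links.items()
        )
        # Put the links before a closing period, if the block has one.
        stem, end = (text[:-1], ".") if text.endswith(".") else (text, "")
        parts.append(f"{escape(stem)} ({anchors}){end}")
    return "".join(parts)


blocks = [
    {"type": "text", "text": "You can start a return from the Orders page.",
     "citations": [{"source": "help.example.com/returns",
                    "title": "How to return an item"}]},
    {"type": "text", "text": " Your refund arrives within 5 business days.",
     "citations": [{"source": "help.example.com/refunds",
                    "title": "When you get your refund"}]},
]
print(render(blocks))
```

A text block that doesn't use a search result has no citations to link, so the helper shows its text as is.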

Quick check

A gardening website has an app that uses Claude to answer questions from its how-to articles. The app sends each matching article as a search result, with citations enabled and the article's web address as the source. How does the app get the web address of each article Claude used?

Searching first, or letting Claude search with a tool

Some customer questions need more than one search. For example, "My blender broke. Can I return it, or is it covered by the warranty?" needs articles about returns and articles about the warranty. The store's app searches the help center once before calling Claude. That one search might not find both kinds of article.

Instead of searching first, the store's app can give Claude a tool that searches the help center. With this tool, Claude decides when to search and writes the search terms. The app runs each search.
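
A definition for such a tool might look like this sketch. The tool name search_help_center, its description, and the query parameter are hypothetical choices for this store.

```python
# Hypothetical tool: the name, description, and "query" parameter are assumptions.
search_tool = {
    "name": "search_help_center",
    # Claude reads the description to decide when to search.
    "description": (
        "Search the store's help center for articles. "
        "Search once for each topic in the customer's question."
    ),
    # A JSON Schema for the input Claude writes when it calls the tool.
    "input_schema": {
        "type": "object",
        "properties": {
            "query": {"type": "string", "description": "The search terms."},
        },
        "required": ["query"],
    },
}
```

The app would include this definition in the tools list of each request.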

When Claude asks for a search, the store's app runs it and replies with a tool_result that contains a search result block for each article the search found. A tool_result that contains search result blocks can't also contain other kinds of blocks, such as text.
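
That reply might be built as in this sketch. It assumes each article is a dictionary with url, title, and text keys. The helper build_tool_reply and the ID "toolu_example" are hypothetical. A real app copies the ID from Claude's tool call.

```python
def build_tool_reply(tool_use_id, articles):
    """Hypothetical helper: a user message that answers one search request."""
    search_results = [
        {
            "type": "search_result",
            "source": article["url"],
            "title": article["title"],
            "content": [{"type": "text", "text": article["text"]}],
            "citations": {"enabled": True},
        }
        for article in articles
    ]
    tool_result = {
        "type": "tool_result",
        "tool_use_id": tool_use_id,  # matches this result to Claude's tool call
        "content": search_results,  # search result blocks only
    }
    return {"role": "user", "content": [tool_result]}


# Assumption: the app's search returns articles in this shape.
articles = [
    {"url": "help.example.com/returns", "title": "How to return an item",
     "text": "Start a return from the Orders page. Returns are free."},
]
reply = build_tool_reply("toolu_example", articles)  # hypothetical ID
print([block["type"] for block in reply["content"][0]["content"]])  # ['search_result']
```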

When the app searches first, it runs the search and sends one user message with the articles and the question, and Claude answers. When Claude does the searching, the app sends the question and Claude calls the tool. The app then runs the search, adds another user message whose tool result contains the articles, and sends the conversation back to Claude, which either answers or asks for another search.
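
The two flows can be compared side by side in a minimal sketch that counts requests. It makes no real API calls. The functions search and fake_claude are hypothetical stand-ins, and fake_claude is scripted to ask for exactly one search when it receives a bare question.

```python
def search(query):
    """Hypothetical stand-in: always returns the same search result block."""
    return [{
        "type": "search_result",
        "source": "help.example.com/returns",
        "title": "How to return an item",
        "content": [{"type": "text", "text": "Start a return from the Orders page."}],
        "citations": {"enabled": True},
    }]


def fake_claude(messages):
    """Hypothetical stand-in for the API: searches once, then answers."""
    if isinstance(messages[-1]["content"], str):  # a bare question, no articles yet
        call = {"type": "tool_use", "id": "toolu_example",  # hypothetical ID and name
                "name": "search_help_center", "input": {"query": "returns"}}
        return {"stop_reason": "tool_use", "content": [call]}
    return {"stop_reason": "end_turn", "content": [{"type": "text", "text": "An answer."}]}


def search_first(question, send):
    """Search, send one message, and return the response and the request count."""
    content = search(question) + [{"type": "text", "text": question}]
    return send([{"role": "user", "content": content}]), 1


def let_claude_search(question, send):
    """Send requests until Claude stops asking for searches."""
    messages = [{"role": "user", "content": question}]
    requests = 0
    while True:
        response = send(messages)
        requests += 1
        if response["stop_reason"] != "tool_use":
            return response, requests
        # Keep Claude's tool calls in the conversation, then answer each one.
        messages.append({"role": "assistant", "content": response["content"]})
        results = [
            {"type": "tool_result", "tool_use_id": block["id"],
             "content": search(block["input"]["query"])}
            for block in response["content"] if block["type"] == "tool_use"
        ]
        messages.append({"role": "user", "content": results})


question = "How do I return an order?"
print(search_first(question, fake_claude)[1])  # 1
print(let_claude_search(question, fake_claude)[1])  # 2
```

A real app would likely cap the number of trips through the loop so that one question can't trigger unlimited requests.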

An app can't know ahead of time what each customer will ask, so it usually picks one approach per feature, searching first or letting Claude search, based on the questions that feature gets:

  • Searching first suits a feature whose questions are all about one topic, such as a help box on the store's returns page that answers questions about returns. For a question like "How do I return an order?", one search for returns finds the right articles. The store's app sends Claude a single request, so the customer gets an answer quickly.
  • Letting Claude search suits a feature that answers questions about anything, such as the store's support chat. For a question like "My blender broke. Can I return it, or is it covered by the warranty?", Claude can search for returns and then search again for the warranty. But each time Claude asks for a search, the store's app has to send Claude another request with what the search found. So even one search takes two requests instead of one, and the customer waits longer.

So the choice comes down to one question: can one search find everything that a feature's questions need? If the answer is yes, searching first is faster, because it takes only one request. If the answer is no, letting Claude search gives answers that cover the whole question.

Quick check

A travel company is adding two features that use Claude. One is a help box on the baggage page that answers questions about baggage, such as "Can I bring a second carry-on?" The other is a trip chat that answers questions about anything to do with a trip, such as "My flight was canceled. Can I get a refund, and does my hotel booking change too?" Which feature should let Claude search the company's help articles with a tool?

Key takeaways

  • Send Claude only the documents that match a question, because sending every document with each question makes requests slow and expensive.
  • Send each document as a search result block with citations enabled, because each citation then gives back the document's source and title for your app to link to.
  • Give Claude a tool that searches your documents only for features whose questions often need more than one search, because searching first takes one request but can miss articles the answer needs.