Reuse a file with the Files API

Lesson 2 · 8 min

A company's app answers employees' questions about the employee handbook. The app sends Claude the whole handbook with every question an employee asks, such as "How many vacation days do I get?" The handbook is a long PDF that's the same in every request. Only the question changes.

The Files API is the part of the Claude API that stores your files. With the Files API, the company's app uploads the employee handbook once. Then each request sends a short file ID in place of the whole handbook. A small request reaches the API faster and stays under the API's limit on request size.
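
A rough sketch shows the size difference. It assumes the app would otherwise send the PDF encoded as base64. The 3 MB handbook size is made up for illustration, and the file ID is a sample value:

```python
import base64

# Assumption: 3 MB of filler bytes stand in for the handbook PDF.
pdf_bytes = b"\x00" * 3_000_000

# A sample file ID, sent in place of the PDF.
sample_file_id = "file_011CNha8iCJcU1wXNR6q4V8w"

# Base64 turns every 3 bytes into 4 characters.
inline_size = len(base64.b64encode(pdf_bytes))
id_size = len(sample_file_id)

print(inline_size)  # 4000000
print(id_size)  # 29
```

Under these assumptions, each request carries 29 characters for the handbook instead of 4 million.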

Upload a file to the Files API

Upload the handbook with client.files.upload(). Anthropic stores the handbook and returns a file ID:

```python
import anthropic

client = anthropic.Anthropic()

with open("handbook.pdf", "rb") as f:
    uploaded = client.files.upload(
        file=("handbook.pdf", f, "application/pdf"),  # name, file, format
    )

file_id = uploaded.id
print(file_id)  # file_011CNha8iCJcU1wXNR6q4V8w
```

Your app sends this file ID in every later request about the handbook, so store the file ID on your server.
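
Here is a minimal sketch of one way to store the ID, assuming a small JSON file is enough. The get_handbook_id() helper and its parameters are hypothetical names, and a real app might use a database instead:

```python
import json
from pathlib import Path


def get_handbook_id(client, pdf_path, store_path):
    """Hypothetical helper: return the saved file ID, uploading only if none is saved."""
    store = Path(store_path)  # assumption: a JSON file on your server holds the ID
    if store.exists():
        return json.loads(store.read_text())["file_id"]

    # No saved ID yet, so upload the PDF once.
    pdf = Path(pdf_path)
    with pdf.open("rb") as f:
        uploaded = client.files.upload(file=(pdf.name, f, "application/pdf"))

    # Save the ID so later calls skip the upload.
    store.write_text(json.dumps({"file_id": uploaded.id}))
    return uploaded.id
```

Call it with get_handbook_id(client, "handbook.pdf", "handbook_id.json"). The first call uploads the handbook. Later calls, even after a restart, read the saved ID.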

Send the file ID in place of the file

To use the handbook in a request, send its file ID in a document block, which is a content block with type set to "document". In the block's source, set type to "file" and file_id to the handbook's file ID. The ask() function below sends any question along with the handbook's file ID:

```python
# Uses client and file_id from the upload example
def ask(question):
    content = [
        {
            "type": "document",
            "source": {"type": "file", "file_id": file_id},  # the handbook's file ID
        },
        {"type": "text", "text": question},  # the only part that changes per request
    ]
    return client.messages.create(
        model="claude-opus-5-5",
        max_tokens=4096,
        messages=[{"role": "user", "content": content}],
    )


# Two questions, one upload
leave = ask("How many weeks of parental leave do employees get?")
vacation = ask("Can I carry unused vacation days into next year?")
```
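
ask() returns the whole message, and the answer is in the message's content blocks. A small sketch pulls out the text, assuming you only want blocks whose type is "text". The answer_text() helper is a hypothetical name:

```python
def answer_text(message):
    """Hypothetical helper: join the text blocks of a message into one string."""
    # Assumption: blocks of any other type can be skipped.
    return "".join(block.text for block in message.content if block.type == "text")
```

For example, print(answer_text(leave)) prints Claude's answer about parental leave.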

A file ID makes each request smaller but not cheaper. Your app sends a short ID in place of the PDF, but the API still gives Claude the whole handbook for each question. So the handbook counts as input tokens in every request, just as it would without a file ID.
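
A rough sketch of the arithmetic makes this concrete. The token counts are made up, total_input_tokens() is a hypothetical helper, and the sketch assumes no caching and ignores any other tokens in the request:

```python
HANDBOOK_TOKENS = 40_000  # assumption: made-up size of the handbook
QUESTION_TOKENS = [12, 11]  # assumption: made-up sizes of two questions


def total_input_tokens(handbook_tokens, question_tokens):
    """Hypothetical helper: add up input tokens across several requests."""
    # The handbook is counted again for every question, with or without a file ID.
    return sum(handbook_tokens + tokens for tokens in question_tokens)


total = total_input_tokens(HANDBOOK_TOKENS, QUESTION_TOKENS)
print(total)  # 80023
```

One upload and two questions still count the handbook twice. To see the real count for a request, check the response's usage, such as leave.usage.input_tokens.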

Quick check

Your app answers customers' questions about a long product manual. Right now the app sends the manual as base64 with every question. What changes if the app uploads the manual once and sends the manual's file ID instead?

Switch to a new file ID when the handbook changes

An uploaded file lasts until you delete it with client.files.delete(file_id). A deleted file can't be recovered.

You also can't edit an uploaded file. When the handbook changes, replace the file in this order:

  1. Upload the new handbook, and save the new file ID.
  2. Switch your requests to the new file ID.
  3. Delete the old file.
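
The three steps can be sketched as one function. This is a minimal sketch, assuming your requests read the current file ID from a shared dictionary. replace_handbook() and config are hypothetical names:

```python
from pathlib import Path


def replace_handbook(client, config, pdf_path):
    """Hypothetical helper: upload, switch, then delete, in that order."""
    old_id = config["file_id"]  # assumption: requests read the ID from this dict

    # 1. Upload the new handbook and save the new file ID.
    pdf = Path(pdf_path)
    with pdf.open("rb") as f:
        new_id = client.files.upload(file=(pdf.name, f, "application/pdf")).id

    # 2. Switch requests to the new file ID.
    config["file_id"] = new_id

    # 3. Delete the old file.
    client.files.delete(old_id)
    return new_id
```

If the upload fails, the function stops before it changes anything, so requests keep using the old file. If several servers send requests, wait until all of them use the new ID before step 3.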

Delete the old file last, because a request that still uses the old file ID fails with a 404 error once the old file is gone.
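
A toy simulation shows why the order matters. It doesn't call the API. A Python set stands in for your uploaded files, and statuses(), the step names and the IDs "old" and "new" are hypothetical:

```python
def statuses(steps):
    """Toy model: run each step, then record the status a request would get."""
    stored = {"old"}  # assumption: a set stands in for your uploaded files
    current = "old"  # the file ID that requests use
    results = []
    for step in steps:
        if step == "upload":
            stored.add("new")
        elif step == "switch":
            current = "new"
        elif step == "delete":
            stored.discard("old")
        # A request that names a missing file gets a 404.
        results.append(200 if current in stored else 404)
    return results


print(statuses(["upload", "switch", "delete"]))  # [200, 200, 200]
print(statuses(["upload", "delete", "switch"]))  # [200, 404, 200]
```

In the second order, every request sent between the delete and the switch fails.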

Key takeaways

  • If you send the same file in many requests, upload it once and send its file ID instead, because a short ID keeps each request small.
  • A file ID makes requests smaller but not cheaper, because the file still counts as input tokens in every request.
  • Switch your requests to a newly uploaded file before you delete the old file, because a request that names a deleted file fails.