Claude can answer questions about images and PDFs. For example, Claude can tell you the month with the highest sales in a chart or the refund deadline in a contract.

To ask about a file, send the file in the same request as your question.

Put the image or PDF and the text in one message

A message's content is either a single string or a list of content blocks. If content is a single string, the API reads the string as text. To ask about an image or a PDF, make content a list with two blocks: one for the image or PDF and one for your question. Each block's type field tells the API what the block contains:

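| To send                           | Set type to | The block is called |
|-----------------------------------|-------------|---------------------|
| Text                              | "text"      | a text block        |
| An image (JPEG, PNG, GIF or WebP) | "image"     | an image block      |
| A PDF                             | "document"  | a document block    |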

Put the image or PDF block before the text block, because Claude tends to give better answers when the image or PDF comes first.
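
Here is a minimal sketch of the two forms of content side by side, with the image block placed first. The variable names and the example.com URL are hypothetical, and the code only builds the messages without sending them:

```python
question = "How many birds are in this picture?"

# Form 1: content is a single string, which the API reads as text.
text_only = {"role": "user", "content": question}

# Form 2: content is a list of blocks, with the image before the text.
with_image = {
    "role": "user",
    "content": [
        {
            "type": "image",
            # Hypothetical URL, used only to fill in the source field.
            "source": {"type": "url", "url": "https://example.com/picture.jpg"},
        },
        {"type": "text", "text": question},
    ],
}

block_types = [block["type"] for block in with_image["content"]]
print(block_types)  # ['image', 'text']
```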

The image or PDF block also needs a source field, which tells the API where the image or PDF comes from. The source can be one of three things:

  • the image or PDF itself, encoded as base64 text inside your request
  • the public URL of an image or PDF
  • the file ID that the Files API returned when you uploaded the image or PDF earlier
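
Each kind of source has its own type and its own fields. As a sketch, the three shapes can be written as three small helpers. The helper names and the sample values are hypothetical and are not part of any SDK:

```python
import base64


def base64_source(data: bytes, media_type: str) -> dict:
    """Hypothetical helper: the file itself, encoded as base64 text."""
    encoded = base64.standard_b64encode(data).decode("utf-8")
    return {"type": "base64", "media_type": media_type, "data": encoded}


def url_source(url: str) -> dict:
    """Hypothetical helper: a public URL that the API fetches."""
    return {"type": "url", "url": url}


def file_source(file_id: str) -> dict:
    """Hypothetical helper: an ID that the Files API returned earlier."""
    return {"type": "file", "file_id": file_id}


# Placeholder values: not a real image, URL or file ID.
sources = [
    base64_source(b"hello", "image/jpeg"),
    url_source("https://example.com/picture.jpg"),
    file_source("example-file-id"),
]
print([source["type"] for source in sources])  # ['base64', 'url', 'file']
```

Of the three shapes, only the base64 source carries a media_type field.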

Send an image whether you have the file, a URL or a file ID

Each example sends the drawing vision-example.jpg with the question "How many birds are in this picture?" Only the source field of the image block changes.

[Image: vision-example.jpg. A drawing of a sunset over mountains and water. Three small birds fly in the upper-left part of the sky.]

Send the image file itself as base64

If the image has no public URL, the API has nowhere to fetch the image from, so you put the image itself in your request. A request is JSON, which is text, and base64 is a way to write any file as text. Convert the image to base64 and put that text in the data field of the image block's source:

python
import base64

with open("vision-example.jpg", "rb") as f:
    image_data = base64.standard_b64encode(f.read()).decode("utf-8")

content = [
    {
        "type": "image",
        "source": {
            "type": "base64",
            "media_type": "image/jpeg",  # the image's format
            "data": image_data,  # the image as base64 text
        },
    },
    {"type": "text", "text": "How many birds are in this picture?"},
]

Send this content in a message, and Claude replies with an answer like this one:

There are 3 birds in the picture, flying in the upper-left part of the sky.
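
To see where content sits in the whole request, here is a minimal sketch of the request body. The model name and the max_tokens value are placeholders, and four bytes stand in for the real image so the sketch runs without a file:

```python
import base64
import json

# Assumption: a stand-in for the image (only the first bytes of a JPEG file).
image_bytes = b"\xff\xd8\xff\xe0"
image_data = base64.standard_b64encode(image_bytes).decode("utf-8")

content = [
    {
        "type": "image",
        "source": {"type": "base64", "media_type": "image/jpeg", "data": image_data},
    },
    {"type": "text", "text": "How many birds are in this picture?"},
]

body = {
    "model": "MODEL_NAME",  # placeholder: use the model you want to call
    "max_tokens": 1024,  # placeholder limit on the length of the reply
    "messages": [{"role": "user", "content": content}],
}

# The base64 string is plain text, so the whole body serializes to JSON.
request_json = json.dumps(body)
print(image_data)  # /9j/4A==
```

With the Anthropic Python SDK, you can pass the same fields as keyword arguments, for example client.messages.create(**body), and the SDK serializes the JSON for you.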

Send an image by its public URL

If the image already has a public URL, the API can fetch the image from that URL. The URL must start with https://, or the API returns a 400 error. Put the URL in the image block's source:

python
{
    "type": "image",
    "source": {
        "type": "url",
        "url": "https://platform.claude.com/docs/images/vision-example.jpg",
    },
}
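
If the URLs come from your users, you can catch the https:// requirement before you send the request. A minimal sketch, where url_image_block is a hypothetical helper that checks only the scheme, not whether the URL is public or reachable:

```python
def url_image_block(url: str) -> dict:
    """Hypothetical helper: build an image block from an https:// URL."""
    if not url.startswith("https://"):
        # The API would reject this URL with a 400 error, so fail early.
        raise ValueError(f"URL must start with https://: {url}")
    return {"type": "image", "source": {"type": "url", "url": url}}


block = url_image_block("https://platform.claude.com/docs/images/vision-example.jpg")

try:
    url_image_block("http://example.com/picture.jpg")  # hypothetical URL
    rejected = False
except ValueError:
    rejected = True

print(rejected)  # True
```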

Send an image you uploaded earlier by its file ID

If the image is large or goes in many of your requests, upload the image once with the Files API. The Files API stores the image and returns a file ID, a short string that names the stored image:

python
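import anthropic

client = anthropic.Anthropic()  # reads your key from ANTHROPIC_API_KEY

with open("vision-example.jpg", "rb") as f:
    uploaded = client.files.upload(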
        file=("vision-example.jpg", f, "image/jpeg"),
    )

Then send uploaded.id in place of the image, and set the type inside source to "file":

python
{
    "type": "image",
    "source": {"type": "file", "file_id": uploaded.id},
}
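
Uploading once only helps if your app remembers the file ID. One way to do that is sketched here with a dictionary that maps each path to its ID. The names get_file_id and fake_upload are hypothetical, and fake_upload stands in for the real upload call so the sketch runs offline:

```python
from typing import Callable

file_ids: dict[str, str] = {}  # path -> file ID, kept in memory


def get_file_id(path: str, upload: Callable[[str], str]) -> str:
    """Hypothetical helper: upload the file the first time, then reuse its ID."""
    if path not in file_ids:
        file_ids[path] = upload(path)
    return file_ids[path]


upload_calls: list[str] = []


def fake_upload(path: str) -> str:
    """Stand-in for the Files API: records the call and returns a made-up ID."""
    upload_calls.append(path)
    return f"example-id-{len(upload_calls)}"


# Three requests use the same image, but only the first one uploads it.
blocks = [
    {
        "type": "image",
        "source": {
            "type": "file",
            "file_id": get_file_id("vision-example.jpg", fake_upload),
        },
    }
    for _ in range(3)
]
print(len(upload_calls))  # 1
```

A dictionary is lost when the process restarts, so a real app would likely keep the IDs in a database instead.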

Send a PDF in a document block

A PDF goes in a document block, which is a block with type set to "document". If you send the PDF itself as base64, also set media_type to application/pdf:

python
import base64

with open("model-card.pdf", "rb") as f:
    pdf_data = base64.standard_b64encode(f.read()).decode("utf-8")

content = [
    {
        "type": "document",
        "source": {
            "type": "base64",
            "media_type": "application/pdf",
            "data": pdf_data,
        },
    },
    {"type": "text", "text": "What are the key findings in this document?"},
]

You can also send a PDF by URL or by file ID. As with an image, only the document block's source changes.
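
A minimal sketch of both forms, assuming the same source shapes as the image examples. The URL and the file ID are hypothetical placeholders:

```python
# A PDF at a public URL (hypothetical address).
pdf_by_url = {
    "type": "document",
    "source": {"type": "url", "url": "https://example.com/model-card.pdf"},
}

# A PDF uploaded earlier with the Files API (hypothetical ID).
pdf_by_file_id = {
    "type": "document",
    "source": {"type": "file", "file_id": "example-file-id"},
}

# Either block goes before the text block.
content = [
    pdf_by_url,
    {"type": "text", "text": "What are the key findings in this document?"},
]
print([block["type"] for block in content])  # ['document', 'text']
```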

For each page of a PDF, the API gives Claude two things: an image of the page and the page's text as a string. So Claude can answer questions about a PDF's charts and diagrams, not only about the PDF's text.

Quick check

Your app sends Claude a company's annual report as a PDF. The revenue for each quarter appears only in a bar chart, not in the report's text. A user asks which quarter had the highest revenue. Can Claude answer?

Choose between base64, a URL and a file ID

On the Claude API, you can send an image or a PDF as base64, by URL or by file ID. The best way depends on where the file is, how big the file is and how many of your requests include the file. Ask in this order:

  1. Does the file have a public URL? Send the file by URL.
  2. If not, is the file large or does the file go in many of your requests? Upload the file once and send the file ID.
  3. Otherwise, send the file as base64.
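
The three questions can be sketched as one function. The name choose_source and its parameters are hypothetical, and what counts as large or reused is left for your app to decide:

```python
def choose_source(has_public_url: bool, is_large: bool, is_reused: bool) -> str:
    """Hypothetical helper: return the type to set inside source."""
    if has_public_url:  # question 1
        return "url"
    if is_large or is_reused:  # question 2
        return "file"
    return "base64"  # question 3


# A small private screenshot that goes in one request.
print(choose_source(has_public_url=False, is_large=False, is_reused=False))  # base64
```

The order of the checks matters: a large file with a public URL is sent by URL, because the first question decides before the second is asked.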

Quick check

Your app lets lawyers ask Claude questions about contracts. Each contract is a private 80-page PDF on your server. A lawyer asks many questions about the same contract. How should your app send the contract?

Key takeaways

  • Put the image or PDF block before the text block in your message, because Claude tends to give better answers when the file comes first.
  • You don't need to pull charts out of a PDF, because Claude gets an image of every page along with the page's text.
  • If a file is large or reused and has no public URL, upload the file once and send the file ID, because base64 puts the whole file in every request.
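
To put a rough number on that last point: base64 writes every 3 bytes as 4 characters, so the text is about a third larger than the file. This sketch counts only the characters your app sends. The file size, the request count and the helper name are hypothetical:

```python
import base64


def base64_length(num_bytes: int) -> int:
    """Hypothetical helper: characters in padded base64, 4 per group of 3 bytes."""
    groups = (num_bytes + 2) // 3  # round up to whole groups of 3 bytes
    return 4 * groups


# Check the formula against the standard library on a small input.
assert base64_length(10) == len(base64.standard_b64encode(bytes(10)))

file_size = 3_000_000  # assumption: a 3 MB file
num_requests = 20  # assumption: 20 requests include the file

per_request = base64_length(file_size)
total = per_request * num_requests
print(per_request)  # 4000000
print(total)  # 80000000
```

With a file ID, the file is uploaded once and each request carries only the short ID.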