Show where Claude's answers about your documents come from

Lesson 3 · 8 min

An online store sells kitchen appliances, such as blenders. The store has an app that uses Claude to answer customers' questions about returns. With each question, the app sends Claude the returns policy. When Claude tells a customer that an opened blender can be returned within 15 days, the customer wants to see where the returns policy says so and double-check the answer. The store also wants to check that the policy really says 15 days.

With citations, Claude's answer to the customer comes with quotes from the returns policy, along with where each quote is in the policy. Next to "You can return an opened blender within 15 days," the answer includes the policy's own sentence: "Opened blenders can be returned within 15 days."

Get citations for your documents

Your app sends Claude a message whose content is a list of blocks. The customer's question goes in a text block, which carries plain text. The returns policy goes in a document block, which carries a document such as a PDF or plain text. To get citations, add "citations": {"enabled": True} to the document block. There's no single setting for a whole request, so if your request has several document blocks, add the field to each one. If some blocks have citations enabled and others don't, the API returns an error.

The code below is the document block for the returns policy, sent as plain text:

python
{
    "type": "document",
    "source": {
        "type": "text",
        "media_type": "text/plain",
        "data": returns_policy,  # the policy's text, as a string
    },
    "title": "Returns policy",  # appears in each citation
    "citations": {"enabled": True},  # gets you citations
}
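
The document block is only one part of the message. Here is a minimal sketch of one way to put several documents and the customer's question into a single message. The helper names document_block and build_messages are hypothetical, and the one-sentence policy text is a placeholder.

```python
def document_block(title, text):
    """Hypothetical helper: wrap plain text in a document block with citations on."""
    return {
        "type": "document",
        "source": {"type": "text", "media_type": "text/plain", "data": text},
        "title": title,
        "citations": {"enabled": True},
    }


def build_messages(documents, question):
    """Hypothetical helper: documents is a list of (title, text) pairs."""
    # Every document goes through the same helper, so all of them have citations on
    content = [document_block(title, text) for title, text in documents]
    # The customer's question goes in a text block after the documents
    content.append({"type": "text", "text": question})
    return [{"role": "user", "content": content}]


returns_policy = "Opened blenders can be returned within 15 days."  # placeholder text
messages = build_messages(
    [("Returns policy", returns_policy)],
    "Can I return a blender I already opened?",
)
```

With the Anthropic Python SDK, you'd pass this list as the messages argument of client.messages.create, along with a model and max_tokens. Building every document block in one place helps you avoid the error for mixing enabled and disabled blocks.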

Citations also work for PDFs, for files you uploaded with the Files API, and in search result blocks, which carry the results of a search your app runs.
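
For a PDF or an uploaded file, the source changes while the citations field stays the same. The sketch below assumes a base64 source for a PDF you send inline and a file source for a file you already uploaded; check both shapes against the current API reference. The helper names are hypothetical.

```python
import base64


def pdf_block(title, pdf_bytes):
    """Hypothetical helper: send a PDF inline, encoded as base64 text."""
    return {
        "type": "document",
        "source": {
            "type": "base64",  # assumed source shape for an inline PDF
            "media_type": "application/pdf",
            "data": base64.standard_b64encode(pdf_bytes).decode("ascii"),
        },
        "title": title,
        "citations": {"enabled": True},
    }


def uploaded_file_block(title, file_id):
    """Hypothetical helper: point to a file you uploaded with the Files API."""
    return {
        "type": "document",
        # Assumed source shape; file_id is the ID you got back from the upload
        "source": {"type": "file", "file_id": file_id},
        "title": title,
        "citations": {"enabled": True},
    }
```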

Find each quote and its place in your document

When your app sends the customer's question, the API responds with Claude's answer split into text blocks. Each text block carries some of the answer's text. With citations, a text block that uses the returns policy also has a citations list. For the question "Can I return a blender I already opened?", Claude's answer looks like this:

python
[
    {"type": "text", "text": "Yes. "},
    {
        "type": "text",
        "text": "You can return an opened blender within 15 days",
        "citations": [
            {
                "type": "char_location",
                "cited_text": "Opened blenders can be returned within 15 days. ",  # the quote
                "document_index": 0,  # which document: the first one you sent
                "document_title": "Returns policy",
                "start_char_index": 47,  # where the quote starts
                "end_char_index": 95,  # the first character after the quote
            }
        ],
    },
    {"type": "text", "text": "."},
]

The start_char_index and end_char_index numbers count characters from the start of the returns policy, beginning at 0. If you send a PDF instead, the citation gives page numbers in start_page_number and end_page_number. Pages count from 1. Like end_char_index, end_page_number is one past the end, so a quote that sits only on page 3 has an end_page_number of 4.
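
Because the end numbers are one past the end, they line up with Python slices and ranges. The sketch below shows this with the 47 and 95 from the example answer. The sentences around the quote are made-up placeholder text, chosen so that the quote starts at character 47, and the helper names are hypothetical.

```python
# Placeholder policy: the first sentence is 47 characters long, trailing space included
returns_policy = (
    "Unopened items can be returned within 30 days. "
    "Opened blenders can be returned within 15 days. "
    "Keep your receipt."
)


def quoted_span(document, citation):
    """Hypothetical helper: the end index is exclusive, like a Python slice."""
    return document[citation["start_char_index"]:citation["end_char_index"]]


def cited_pages(citation):
    """Hypothetical helper: pages count from 1 and the end page is exclusive."""
    return list(range(citation["start_page_number"], citation["end_page_number"]))


span = quoted_span(returns_policy, {"start_char_index": 47, "end_char_index": 95})
print(repr(span))  # 'Opened blenders can be returned within 15 days. '

pages = cited_pages({"start_page_number": 3, "end_page_number": 4})
print(pages)  # [3]
```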

One way to show the customer where the answer comes from is a small link next to Claude's words. A citation for a document has no web address, so your app decides what the link opens. For example, the link can open the returns policy at the quoted sentence. The start and end numbers tell your app where that sentence is.
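
As a rough sketch, the app could turn the answer's text blocks into HTML and add a numbered link after each cited block. The render_answer helper, the /view path, and its doc, start, and end parameters are all hypothetical: your app defines its own. The sketch assumes the blocks are plain dictionaries with character-based citations.

```python
from html import escape
from urllib.parse import urlencode


def render_answer(blocks):
    """Hypothetical helper: join the text blocks and link each citation."""
    parts = []
    count = 0
    for block in blocks:
        parts.append(escape(block["text"]))
        # Blocks that don't use the document may have no citations list
        for citation in block.get("citations") or []:
            count += 1
            query = urlencode({
                "doc": citation["document_index"],
                "start": citation["start_char_index"],
                "end": citation["end_char_index"],
            })
            # /view is a hypothetical page in your app that highlights the quote
            parts.append(f' <a href="/view?{escape(query)}">[{count}]</a>')
    return "".join(parts)


answer = [
    {"type": "text", "text": "Yes. "},
    {
        "type": "text",
        "text": "You can return an opened blender within 15 days",
        "citations": [
            {"document_index": 0, "start_char_index": 47, "end_char_index": 95}
        ],
    },
    {"type": "text", "text": "."},
]
html = render_answer(answer)
```

The page behind the link can read the three parameters, load the right document, and highlight the characters from start up to end.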

Use the quotes to check what Claude says about your documents

The API copies cited_text straight from your document, so a citation always quotes real text. But Claude's own words next to the quote can still get the policy wrong. The quote lets anyone who reads the answer check Claude's words against the policy itself.
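
Your app can also run a simple check of its own. The sketch below is only a heuristic, not an API feature: it flags numbers that appear in Claude's words but not in the quote. The helper name unsupported_numbers is hypothetical, and the wrong "20 days" answer is made up for illustration.

```python
import re


def unsupported_numbers(block):
    """Hypothetical heuristic: digits in Claude's words that no quote contains."""
    quotes = " ".join(c["cited_text"] for c in block.get("citations") or [])
    said = set(re.findall(r"\d+", block["text"]))
    quoted = set(re.findall(r"\d+", quotes))
    return said - quoted


# Made-up wrong answer: Claude's words and the quote disagree
block = {
    "type": "text",
    "text": "You can return an opened blender within 20 days",
    "citations": [{"cited_text": "Opened blenders can be returned within 15 days. "}],
}
print(unsupported_numbers(block))  # {'20'}
```

A check like this misses numbers written as words, such as "two years," so treat it as a way to pick answers for a person to review.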

If you send Claude several documents, document_index tells you which document a quote comes from. The first document you send is 0 and the second is 1.

For example, a customer asks: "My opened blender broke after a month. Can I still return it, or is it covered?" The app sends the returns policy first and the warranty second. Claude's answer says two things, and each comes with a quote from one of the documents:

  • The returns policy, with document_index 0:
    • Claude says: "You can return an opened blender only within 15 days."
    • The quote: "Opened blenders can be returned within 15 days."
  • The warranty, with document_index 1:
    • Claude says: "The blender's motor is covered for two years."
    • The quote: "The motor is covered for two years."

Each quote says the same thing as Claude's words, so the answer holds up when someone checks it.
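
If your app keeps its documents in a list, in the order it sent them, document_index works as an index into that list. Here is a minimal sketch that pairs each claim with its document and quote. The claims_with_sources helper is hypothetical, and the citations are trimmed to the two fields it reads.

```python
# Titles in the same order the app sent the documents
titles = ["Returns policy", "Warranty"]


def claims_with_sources(blocks, titles):
    """Hypothetical helper: one (claim, document title, quote) row per citation."""
    return [
        (block["text"], titles[c["document_index"]], c["cited_text"])
        for block in blocks
        for c in block.get("citations") or []
    ]


answer = [
    {
        "type": "text",
        "text": "You can return an opened blender only within 15 days.",
        "citations": [{
            "document_index": 0,
            "cited_text": "Opened blenders can be returned within 15 days.",
        }],
    },
    {
        "type": "text",
        "text": "The blender's motor is covered for two years.",
        "citations": [{
            "document_index": 1,
            "cited_text": "The motor is covered for two years.",
        }],
    },
]

for claim, title, quote in claims_with_sources(answer, titles):
    print(f"Claude says: {claim}\n{title}: {quote}\n")
```

If you change the order of the documents in the request, change the order of the list too, because each citation's document_index follows the order you sent.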

Quick check

An online store has an app that uses Claude to answer customers' questions about returns. Claude's answer to a customer says "You can return an opened blender within 30 days." The quote in its citation says "Opened blenders can be returned within 15 days." What does this tell you?

What Claude can and can't cite in your documents

Claude can cite only the text in a document's source, so it can't cite any of these:

  • the title field, even though Claude reads it
  • an image, including an image inside a PDF
  • a scanned PDF that has no extractable text

For example, Claude can still answer questions about a scanned warranty, but it can't cite the warranty, so the answers have no quotes to check.
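
Your app may want to tell the customer when an answer has nothing to check. One possible sketch is below; the source_note helper and the wording of the note are hypothetical, and the blocks are assumed to be plain dictionaries.

```python
def source_note(blocks):
    """Hypothetical helper: return a note when no block has a citation, else None."""
    if any(block.get("citations") for block in blocks):
        return None
    return "This answer has no quotes from the document."  # example wording


# An answer about a scanned warranty: text blocks, but no citations lists
answer = [{"type": "text", "text": "The blender's motor is covered for two years."}]
print(source_note(answer))  # This answer has no quotes from the document.
```

An answer with no citations doesn't prove the document is a scan, since Claude may not have used the document at all.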

Quick check

Your app sends Claude a signed lease as a PDF, with citations enabled. The PDF is a scan of the paper lease. Claude answers questions about the lease, but it doesn't cite the lease. Why?

Key takeaways

  • Use citations when people need to see where Claude's answers about your documents come from, because each citation gives a quote and where that quote is in the document.
  • A citation's quote is real text from your document, so people can use it to check whether Claude's words are right.
  • Claude can cite only text, so it can answer questions about images and scanned documents that have no extractable text, but it can't cite them.